# mcp-server-dev

Skills for designing and building Model Context Protocol (MCP) servers for use with Claude.

## What's inside

Three skills compose into a full build path:

| Skill | Purpose |
|---|---|
| **`build-mcp-server`** | Entry point. Asks about the use case, picks a deployment model (remote HTTP / MCPB / local stdio) and a tool-design pattern, then routes to a specialized skill. |
| **`build-mcp-app`** | Adds interactive UI widgets (forms, pickers, confirm dialogs) rendered inline in chat. Works on remote servers and MCPB bundles. |
| **`build-mcpb`** | Packages a local stdio server and its runtime as an MCP Bundle (MCPB) so users can install it without setting up Node or Python. For servers that must touch the local machine. |

## How it works

`build-mcp-server` is the front door. It asks what you're connecting to, who'll use it, how big the action surface is, and whether you need in-chat UI. From those answers it recommends one of four paths:

- **Remote streamable-HTTP** (the default recommendation for anything wrapping a cloud API): scaffolded inline by the entry skill
- **MCP app**: hands off to `build-mcp-app`
- **MCPB**: hands off to `build-mcpb`
- **Local stdio prototype**: scaffolded inline, with a note on upgrading to MCPB
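
The choice among these four paths can be sketched as a small decision function. This is a rough model, not the skill's actual logic: the `Answers` fields and the `recommend_path` helper are invented for illustration, the branches follow the decision matrix in the `build-mcp-server` skill, and the action-surface question is left out.

```python
from dataclasses import dataclass


@dataclass
class Answers:
    """Hypothetical summary of the answers the entry skill collects."""

    needs_chat_ui: bool = False          # forms, pickers, confirm dialogs
    touches_local_machine: bool = False  # must run on the user's machine
    shared_with_others: bool = True      # False for a personal prototype


def recommend_path(answers: Answers) -> tuple:
    """Return (path, builder)."""
    if answers.needs_chat_ui:
        return ("MCP app", "build-mcp-app")
    if not answers.shared_with_others:
        # A personal prototype stays on local stdio.
        return ("local stdio prototype", "inline")
    if answers.touches_local_machine:
        return ("MCPB", "build-mcpb")
    # Default recommendation, e.g. for a wrapper around a cloud API.
    return ("remote streamable-HTTP", "inline")


print(recommend_path(Answers()))  # ('remote streamable-HTTP', 'inline')
```

Widgets work on both remote servers and MCPB bundles, so the MCP app branch does not settle the deployment model by itself.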

Each skill ships reference files for the parts that don't fit in its main instructions: auth flows (Dynamic Client Registration, DCR, and Client ID Metadata Documents, CIMD), tool-description writing, widget templates, manifest schemas, and security hardening.
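
As a minimal sketch of what tool-description writing involves, here is one tool definition. The `name`, `description`, and `inputSchema` fields come from the MCP specification; the `search_tickets` tool, its parameters, and its wording are hypothetical and are not taken from the reference files.

```python
import json

# Hypothetical tool: the name, parameters, and wording are illustrative only.
search_tickets = {
    "name": "search_tickets",
    # State what the tool does, what it returns, and what it does not do.
    "description": (
        "Search support tickets by keyword. Returns ticket IDs and titles, "
        "newest first. Read-only: does not create or modify tickets."
    ),
    # JSON Schema describing the arguments the model may pass.
    "inputSchema": {
        "type": "object",
        "properties": {
            "query": {
                "type": "string",
                "description": "Keywords to match against ticket titles.",
            },
            "limit": {
                "type": "integer",
                "description": "Maximum number of results to return.",
                "minimum": 1,
            },
        },
        "required": ["query"],
    },
}

# Print the definition as JSON.
print(json.dumps(search_tickets, indent=2))
```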

## Usage

Ask Claude to "help me build an MCP server" and the entry skill will trigger, or invoke it directly:

```
/mcp-server-dev:build-mcp-server
```
