---
name: build-mcp-app
description: This skill should be used when the user wants to build an "MCP app", add "interactive UI" or "widgets" to an MCP server, "render components in chat", build "MCP UI resources", make a tool that shows a "form", "picker", "dashboard" or "confirmation dialog" inline in the conversation, or mentions "apps SDK" in the context of MCP. Use AFTER the build-mcp-server skill has settled the deployment model, or when the user already knows they want UI widgets.
version: 0.1.0
---

# Build an MCP App (Interactive UI Widgets)

An MCP app is a standard MCP server that **also serves UI resources**: interactive components rendered inline in the chat surface. Build it once and it runs in Claude *and* ChatGPT, plus any other host that implements the apps surface.

The UI layer is **additive**. Under the hood it's still tools, resources, and the same wire protocol. If you haven't built a plain MCP server before, the `build-mcp-server` skill covers the base layer. This skill adds widgets on top.

> **Testing in Claude:** Add the server as a custom connector in claude.ai (via a Cloudflare tunnel for local dev) — this exercises the real iframe sandbox and `hostContext`. See https://claude.com/docs/connectors/building/testing.

## Claude host specifics

| `_meta.ui.*` key | Where | Effect |
|---|---|---|
| `resourceUri` | tool | Which `ui://` resource the host renders for this tool's results. |
| `visibility: ["app"]` | tool | Hide a widget-only helper tool (e.g. geometry/image fetcher called via `callServerTool`) from Claude's tool list. |
| `prefersBorder: false` | resource | Drop the host's outer card border (mobile). |
| `csp.{connectDomains, resourceDomains, baseUriDomains}` | resource | Declare external origins; default is block-all. `frameDomains` is currently restricted in Claude. |

- `hostContext.safeAreaInsets: {top, right, bottom, left}` (px) — honor these for notches and the composer overlay.
- Directory submission requires OAuth or **authless** (`none`) auth, tool `annotations`, and 3–5 PNG screenshots. A static bearer token is for private deployments only and blocks listing. See `references/directory-checklist.md`.
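
A minimal sketch of how these keys and insets fit together. The origins, the variable names, and the `safeAreaPadding` helper are hypothetical; only the key names come from the table and list in this section.

```typescript
// Tool-level `_meta`: hide a widget-only helper from Claude's tool list.
const helperToolMeta = {
  ui: { visibility: ["app"] },
};

// Resource-level `_meta`. The origins are hypothetical placeholders.
const pickerResourceMeta = {
  ui: {
    prefersBorder: false,
    csp: {
      connectDomains: ["https://api.example.com"],
      resourceDomains: ["https://cdn.example.com"],
    },
  },
};

interface SafeAreaInsets {
  top: number;
  right: number;
  bottom: number;
  left: number;
}

// Hypothetical helper: turn the insets into a CSS `padding` shorthand
// (top, right, bottom, left). Falls back to zero if the host sends none.
function safeAreaPadding(insets?: SafeAreaInsets): string {
  if (!insets) return "0px";
  return `${insets.top}px ${insets.right}px ${insets.bottom}px ${insets.left}px`;
}
```

In the widget, something like `document.body.style.padding = safeAreaPadding(app.getHostContext()?.safeAreaInsets)` after `connect()` would apply it.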

---

## When a widget beats plain text

Don't add UI for its own sake — most tools are fine returning text or JSON. Add a widget when one of these is true:

| Signal | Widget type |
|---|---|
| Tool needs structured input Claude can't reliably infer | Form |
| User must pick from a list Claude can't rank (files, contacts, records) | Picker / table |
| Destructive or billable action needs explicit confirmation | Confirm dialog |
| Output is spatial or visual (charts, maps, diffs, previews) | Display widget |
| Long-running job the user wants to watch | Progress / live status |

If none apply, skip the widget. Text is faster to build and faster for the user.

---

## Widgets vs Elicitation — route correctly

Before building a widget, check whether **elicitation** covers the need. Elicitation is spec-native, needs no UI code, and works in any compliant host.

| Need | Elicitation | Widget |
|---|---|---|
| Confirm yes/no | ✅ | overkill |
| Pick from short enum | ✅ | overkill |
| Fill a flat form (name, email, date) | ✅ | overkill |
| Pick from a large/searchable list | ❌ (no scroll/search) | ✅ |
| Visual preview before choosing | ❌ | ✅ |
| Chart / map / diff view | ❌ | ✅ |
| Live-updating progress | ❌ | ✅ |

If elicitation covers it, use it. See `../build-mcp-server/references/elicitation.md`.
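
The routing table can be sketched as a small decision function. The `Need` type is for illustration; the cutoff of 100+ items for a scrollable/searchable list comes from `../build-mcp-server/references/elicitation.md`.

```typescript
// Hypothetical model of the "Need" column.
type Need =
  | { kind: "confirm" }
  | { kind: "flatForm" }
  | { kind: "pick"; optionCount: number; needsPreview: boolean }
  | { kind: "visual" } // chart, map, diff view
  | { kind: "progress" };

// Scrollable/searchable lists (100+ items) call for a widget.
const LARGE_LIST_MIN = 100;

function chooseUi(need: Need): "elicitation" | "widget" {
  switch (need.kind) {
    case "confirm":
    case "flatForm":
      return "elicitation";
    case "pick":
      // Long lists need scroll/search; previews need rendering.
      return need.optionCount >= LARGE_LIST_MIN || need.needsPreview
        ? "widget"
        : "elicitation";
    case "visual":
    case "progress":
      return "widget";
  }
}
```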

---

## Architecture: two deployment shapes

### Remote MCP app (most common)

Hosted streamable-HTTP server. Widget templates are served as **resources**; tool results reference them. The host fetches the resource, renders it in an iframe sandbox, and brokers messages between the widget and Claude.

```
┌──────────┐  tools/call   ┌────────────┐
│  Claude  │─────────────> │ MCP server │
│   host   │<── result ────│  (remote)  │
│          │  + widget ref │            │
│          │               │            │
│          │ resources/read│            │
│          │─────────────> │  widget    │
│ ┌──────┐ │<── template ──│  HTML/JS   │
│ │iframe│ │               └────────────┘
│ │widget│ │
│ └──────┘ │
└──────────┘
```

### MCPB-packaged MCP app (local + UI)

Same widget mechanism, but the server runs locally inside an MCPB bundle. Use this when the widget needs to drive a **local** application — e.g., a file picker that browses the actual local disk, a dialog that controls a desktop app.

For MCPB packaging mechanics, defer to the **`build-mcpb`** skill. Everything below applies to both shapes.

---

## How widgets attach to tools

A widget-enabled tool has **two separate registrations**:

1. **The tool** declares a UI resource via `_meta.ui.resourceUri`. Its handler returns plain text/JSON — NOT the HTML.
2. **The resource** is registered separately and serves the HTML.

When Claude calls the tool, the host sees `_meta.ui.resourceUri`, fetches that resource, renders it in an iframe, and pipes the tool's return value into the iframe via the `ontoolresult` event.

```typescript
import { McpServer } from "@modelcontextprotocol/sdk/server/mcp.js";
import { registerAppTool, registerAppResource, RESOURCE_MIME_TYPE }
  from "@modelcontextprotocol/ext-apps/server";
import { z } from "zod";

const server = new McpServer({ name: "contacts", version: "1.0.0" });

// 1. The tool — returns DATA, declares which UI to show
registerAppTool(server, "pick_contact", {
  description: "Open an interactive contact picker",
  annotations: { title: "Pick Contact", readOnlyHint: true },
  inputSchema: { filter: z.string().optional() },
  _meta: { ui: { resourceUri: "ui://widgets/contact-picker.html" } },
}, async ({ filter }) => {
  // `db` stands in for your own data layer
  const contacts = await db.contacts.search(filter);
  // Plain JSON — the widget receives this via ontoolresult
  return { content: [{ type: "text", text: JSON.stringify(contacts) }] };
});

// 2. The resource — serves the HTML
registerAppResource(
  server,
  "Contact Picker",
  "ui://widgets/contact-picker.html",
  {},
  async () => ({
    contents: [{
      uri: "ui://widgets/contact-picker.html",
      mimeType: RESOURCE_MIME_TYPE,
      text: pickerHtml,  // your HTML string
    }],
  }),
);
```

The URI scheme `ui://` is convention. The mime type MUST be `RESOURCE_MIME_TYPE` (`"text/html;profile=mcp-app"`) — this is how the host knows to render it as an interactive iframe, not just display the source.
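
Because the two registrations are linked only by a URI string, a typo or a wrong MIME type is easy to miss. A minimal sketch of a pre-flight check, assuming simplified `ToolDecl` / `ResourceDecl` shapes; `findWiringProblems` is a hypothetical helper, not part of the SDK.

```typescript
// Same value that @modelcontextprotocol/ext-apps/server exports.
const RESOURCE_MIME_TYPE = "text/html;profile=mcp-app";

// Assumed, simplified shapes: only the fields this check reads.
interface ToolDecl {
  name: string;
  _meta?: { ui?: { resourceUri?: string } };
}
interface ResourceDecl {
  uri: string;
  mimeType?: string;
}

// Hypothetical helper: returns one message per broken tool-to-resource link.
function findWiringProblems(tools: ToolDecl[], resources: ResourceDecl[]): string[] {
  const problems: string[] = [];
  for (const tool of tools) {
    const uri = tool._meta?.ui?.resourceUri;
    if (uri === undefined) continue; // plain tool, no widget
    const resource = resources.find((r) => r.uri === uri);
    if (!resource) {
      problems.push(`${tool.name}: no resource registered at ${uri}`);
    } else if (resource.mimeType !== RESOURCE_MIME_TYPE) {
      problems.push(`${tool.name}: ${uri} has MIME type ${resource.mimeType}`);
    }
  }
  return problems;
}
```

One way to use it is to feed in the `tools/list` result and the `contents` entries returned by `resources/read`, and fail CI if the list is non-empty.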

---

## Widget runtime — the `App` class

Inside the iframe, your script talks to the host via the `App` class from `@modelcontextprotocol/ext-apps`. This is a **persistent bidirectional connection** — the widget stays alive as long as the conversation is active, receiving new tool results and sending user actions.

```html
<script type="module">
  /* ext-apps bundle inlined at build time → globalThis.ExtApps */
  /*__EXT_APPS_BUNDLE__*/
  const { App } = globalThis.ExtApps;

  const app = new App({ name: "ContactPicker", version: "1.0.0" }, {});

  // Set handlers BEFORE connecting
  app.ontoolresult = ({ content }) => {
    const contacts = JSON.parse(content[0].text);
    render(contacts);  // your own rendering function
  };

  await app.connect();

  // Later, when the user clicks something:
  function onPick(contact) {
    app.sendMessage({
      role: "user",
      content: [{ type: "text", text: `Selected contact: ${contact.id}` }],
    });
  }
</script>
```

The `/*__EXT_APPS_BUNDLE__*/` placeholder gets replaced by the server at startup with the contents of `@modelcontextprotocol/ext-apps/app-with-deps` — see `references/iframe-sandbox.md` for why this is necessary and the rewrite snippet. **Do not** `import { App } from "https://esm.sh/..."`; the iframe's CSP blocks the transitive dependency fetches and the widget renders blank.

| Method | Direction | Use for |
|---|---|---|
| `app.ontoolresult = fn` | Host → widget | Receive the tool's return value |
| `app.ontoolinput = fn` | Host → widget | Receive the tool's input args (what Claude passed) |
| `app.sendMessage({...})` | Widget → host | Inject a message into the conversation |
| `app.updateModelContext({...})` | Widget → host | Update context silently (no visible message) |
| `app.callServerTool({name, arguments})` | Widget → server | Call another tool on your server |
| `app.openLink({url})` | Widget → host | Open a URL in a new tab (sandbox blocks `window.open`) |
| `app.getHostContext()` / `app.onhostcontextchanged` | Host → widget | Theme, host CSS vars, `containerDimensions`, `displayMode`, `deviceCapabilities` |
| `app.requestDisplayMode({mode})` | Widget → host | Ask for `inline` / `pip` / `fullscreen` |
| `app.downloadFile({name, mimeType, content})` | Widget → host | Host-mediated download (base64 content) |
| `new App(info, caps, {autoResize: true})` | — | Iframe height tracks rendered content |

`sendMessage` is the typical "user picked something, tell Claude" path. `updateModelContext` is for state that Claude should know about but shouldn't clutter the chat. `openLink` is **required** for any outbound navigation — `window.open` and `<a target="_blank">` are blocked by the sandbox attribute.
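
A minimal sketch of routing three kinds of user action to those three methods. `WidgetApp` is an assumed slice of the `App` class, the handler names are hypothetical, and the `{ content }` payload for `updateModelContext` is an assumption; check `references/apps-sdk-messages.md` for the exact shape.

```typescript
type TextBlock = { type: "text"; text: string };

// Assumed subset of `App`: only the methods these handlers call.
interface WidgetApp {
  sendMessage(params: { role: "user"; content: TextBlock[] }): unknown;
  updateModelContext(params: { content: TextBlock[] }): unknown; // assumed payload
  openLink(params: { url: string }): unknown;
}

// Hypothetical factory: pass the connected `app`, wire the results to DOM events.
function createHandlers(app: WidgetApp) {
  const asText = (text: string): TextBlock[] => [{ type: "text", text }];
  return {
    // A decision Claude should act on: visible message in the chat.
    onConfirm: (id: string) =>
      app.sendMessage({ role: "user", content: asText(`Selected contact: ${id}`) }),
    // Background state: Claude sees it, the chat stays clean.
    onFilterChange: (filter: string) =>
      app.updateModelContext({ content: asText(`Current filter: ${filter}`) }),
    // Outbound navigation: must go through the host.
    onProfileClick: (url: string) => app.openLink({ url }),
  };
}
```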

**What widgets cannot do:**
- Access the host page's DOM, cookies, or storage
- Make network calls to arbitrary origins (CSP-restricted — route through `callServerTool`)
- Open popups or navigate directly — use `app.openLink({url})`
- Load remote images reliably — inline as `data:` URLs server-side
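
Since the widget can't reach arbitrary origins, one workaround is to let a server tool do the fetch and return JSON. A minimal sketch, assuming the helper tool puts JSON in a text content block; `fetchViaServer` and the simplified types are hypothetical.

```typescript
// Assumed, simplified shape of a tool result.
interface ToolResult {
  content: { type: string; text?: string }[];
  isError?: boolean;
}

// Assumed subset of `App`: only the method this helper calls.
interface ServerCaller {
  callServerTool(params: {
    name: string;
    arguments: Record<string, unknown>;
  }): Promise<ToolResult>;
}

// Hypothetical helper: call a server tool and parse its first text block as JSON.
async function fetchViaServer<T>(
  app: ServerCaller,
  toolName: string,
  args: Record<string, unknown>,
): Promise<T> {
  const result = await app.callServerTool({ name: toolName, arguments: args });
  const text = result.content.find((c) => c.type === "text")?.text;
  if (result.isError || text === undefined) {
    throw new Error(`${toolName} failed: ${text ?? "no text content"}`);
  }
  return JSON.parse(text) as T;
}
```

Marking the helper tool with `visibility: ["app"]` keeps it out of Claude's tool list.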

Keep widgets **small and single-purpose**. A picker picks. A chart displays. Don't build a whole sub-app inside the iframe — split it into multiple tools with focused widgets.

---

## Scaffold: minimal picker widget

**Install:**

```bash
npm install @modelcontextprotocol/sdk @modelcontextprotocol/ext-apps zod express
```

**Server (`src/server.ts`):**

```typescript
import { McpServer } from "@modelcontextprotocol/sdk/server/mcp.js";
import { StreamableHTTPServerTransport } from "@modelcontextprotocol/sdk/server/streamableHttp.js";
import { registerAppTool, registerAppResource, RESOURCE_MIME_TYPE }
  from "@modelcontextprotocol/ext-apps/server";
import express from "express";
import { readFileSync } from "node:fs";
import { createRequire } from "node:module";
import { z } from "zod";

const require = createRequire(import.meta.url);
const server = new McpServer({ name: "contact-picker", version: "1.0.0" });

// Inline the ext-apps browser bundle into the widget HTML.
// The iframe CSP blocks CDN script fetches — bundling is mandatory.
const bundle = readFileSync(
  require.resolve("@modelcontextprotocol/ext-apps/app-with-deps"), "utf8",
).replace(/export\{([^}]+)\};?\s*$/, (_, body) =>
  "globalThis.ExtApps={" +
  body.split(",").map((p) => {
    const [local, exported] = p.split(" as ").map((s) => s.trim());
    return `${exported ?? local}:${local}`;
  }).join(",") + "};",
);
const pickerHtml = readFileSync("./widgets/picker.html", "utf8")
  .replace("/*__EXT_APPS_BUNDLE__*/", () => bundle);

registerAppTool(server, "pick_contact", {
  description: "Open an interactive contact picker. User selects one contact.",
  annotations: { title: "Pick Contact", readOnlyHint: true },
  inputSchema: { filter: z.string().optional().describe("Name/email prefix filter") },
  _meta: { ui: { resourceUri: "ui://widgets/picker.html" } },
}, async ({ filter }) => {
  const contacts = await db.contacts.search(filter ?? "");
  return { content: [{ type: "text", text: JSON.stringify(contacts) }] };
});

registerAppResource(server, "Contact Picker", "ui://widgets/picker.html", {},
  async () => ({
    contents: [{ uri: "ui://widgets/picker.html", mimeType: RESOURCE_MIME_TYPE, text: pickerHtml }],
  }),
);

const app = express();
app.use(express.json());
app.post("/mcp", async (req, res) => {
  const transport = new StreamableHTTPServerTransport({ sessionIdGenerator: undefined });
  res.on("close", () => transport.close());
  await server.connect(transport);
  await transport.handleRequest(req, res, req.body);
});
app.listen(process.env.PORT ?? 3000);
```
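
The scaffold passes `() => bundle` rather than `bundle` to `replace` because a string replacement interprets `$` patterns such as `$&`, which minified code may contain. A minimal sketch of the difference, using a hypothetical one-line `fakeBundle`:

```typescript
const PLACEHOLDER = "/*__EXT_APPS_BUNDLE__*/";
const template = `<script type="module">${PLACEHOLDER}</script>`;

// Hypothetical bundle fragment that happens to contain `$&`.
const fakeBundle = 's.replace(x,"$&")';

// String replacement: `$&` expands to the matched placeholder text.
const corrupted = template.replace(PLACEHOLDER, fakeBundle);
// → <script type="module">s.replace(x,"/*__EXT_APPS_BUNDLE__*/")</script>

// Function replacement: the return value is inserted verbatim.
const intact = template.replace(PLACEHOLDER, () => fakeBundle);
// → <script type="module">s.replace(x,"$&")</script>
```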

For local-only widget apps (driving a desktop app, reading local files), swap the transport to `StdioServerTransport` and package via the `build-mcpb` skill.

**Widget (`widgets/picker.html`):**

```html
<!doctype html>
<meta charset="utf-8" />
<style>
  body { font: 14px system-ui; margin: 0; }
  ul { list-style: none; padding: 0; margin: 0; max-height: 300px; overflow-y: auto; }
  li { padding: 10px 14px; cursor: pointer; border-bottom: 1px solid #eee; }
  li:hover { background: #f5f5f5; }
  .sub { color: #666; font-size: 12px; }
</style>
<ul id="list"></ul>
<script type="module">
/*__EXT_APPS_BUNDLE__*/
const { App } = globalThis.ExtApps;
(async () => {
  const app = new App({ name: "ContactPicker", version: "1.0.0" }, {});
  const ul = document.getElementById("list");

  app.ontoolresult = ({ content }) => {
    const contacts = JSON.parse(content[0].text);
    ul.innerHTML = "";
    for (const c of contacts) {
      const li = document.createElement("li");
      li.innerHTML = `<div>${c.name}</div><div class="sub">${c.email}</div>`;
      li.addEventListener("click", () => {
        app.sendMessage({
          role: "user",
          content: [{ type: "text", text: `Selected contact: ${c.id} (${c.name})` }],
        });
      });
      ul.append(li);
    }
  };

  await app.connect();
})();
</script>
```

See `references/widget-templates.md` for more widget shapes.

---

## Design notes that save you a rewrite

**One widget per tool.** Resist the urge to build one mega-widget that does everything. One tool → one focused widget → one clear result shape. Claude reasons about these far better.

**Tool description must mention the widget.** Claude only sees the tool description when deciding what to call. "Opens an interactive picker" in the description is what makes Claude reach for it instead of guessing an ID.

**Widgets are optional at runtime.** Hosts that don't support the apps surface simply ignore `_meta.ui` and render the tool's text content normally. Since your tool handler already returns meaningful text/JSON (the widget's data), degradation is automatic — Claude sees the data directly instead of via the widget.

**Don't block on widget results for read-only tools.** A widget that just *displays* data (chart, preview) shouldn't require a user action to complete. Return the display widget *and* a text summary in the same result so Claude can continue reasoning without waiting.
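
A minimal sketch of such a result, assuming the widget reads `content[0]` as in the picker scaffold. The `ChartPoint` type and the summary wording are hypothetical.

```typescript
// Hypothetical data shape for a chart widget.
interface ChartPoint {
  label: string;
  value: number;
}

function chartResult(points: ChartPoint[]) {
  const total = points.reduce((sum, p) => sum + p.value, 0);
  return {
    content: [
      // First block: the data the widget parses in ontoolresult.
      { type: "text" as const, text: JSON.stringify(points) },
      // Second block: a summary Claude can reason from right away.
      { type: "text" as const, text: `Chart of ${points.length} points, total ${total}.` },
    ],
  };
}
```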

**Layout-fork by item count, not by tool count.** If one use case is "show one result in detail" and another is "show many results side-by-side", don't make two tools. Make one tool that accepts `items[]` and let the widget pick a layout: `items.length === 1` → detail view, `> 1` → carousel. This keeps the server schema simple and lets Claude choose the item count naturally.
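
The fork can be sketched as one function in the widget. `pickLayout` is a hypothetical name, and the `empty` case is an assumption added to cover a zero-item result.

```typescript
type WidgetLayout = "empty" | "detail" | "carousel";

// Hypothetical helper: the layout depends only on how many items arrived.
function pickLayout(items: unknown[]): WidgetLayout {
  if (items.length === 0) return "empty"; // assumption: show an empty state
  return items.length === 1 ? "detail" : "carousel";
}
```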

**Put Claude's reasoning in the payload.** A short `note` field on each item (why Claude picked it) rendered as a callout on the card gives users the reasoning inline with the choice. Mention this field in the tool description so Claude populates it.
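
A minimal sketch of both halves: a description that asks for `note`, and a callout renderer. The description text, the `callout` class, and the helper names are hypothetical. The note is escaped because it is model-generated text going into HTML.

```typescript
// Hypothetical description: naming the field prompts Claude to fill it.
const toolDescription =
  "Show items as cards in an interactive widget. " +
  "For each item, set `note` to one sentence on why you picked it.";

interface CardItem {
  id: string;
  note?: string;
}

// Replace HTML-significant characters with numeric character references.
function escapeHtml(text: string): string {
  return text.replace(/[&<>"']/g, (ch) => `&#${ch.charCodeAt(0)};`);
}

// Returns an empty string when there is no note, so the card has no empty box.
function noteCallout(item: CardItem): string {
  return item.note ? `<p class="callout">${escapeHtml(item.note)}</p>` : "";
}
```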

**Normalize image shapes server-side.** If your data source returns images with widely varying aspect ratios, rewrite each image URL to a predictable variant (e.g. square-bounded) *before* fetching it to inline as a `data:` URL. Then give the widget's image container a fixed `aspect-ratio` and the image `object-fit: contain` so everything sits centered.
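
A minimal server-side sketch, assuming a runtime with global `fetch` and `btoa` and an image source that resizes through query parameters. The `w` / `h` / `fit` parameters, the 256px size, and the function names are hypothetical; substitute whatever your source supports.

```typescript
// Hypothetical resize parameters: ask for a variant bounded by a square.
function squareVariant(imageUrl: string, size: number): string {
  const url = new URL(imageUrl);
  url.searchParams.set("w", String(size));
  url.searchParams.set("h", String(size));
  url.searchParams.set("fit", "bound");
  return url.toString();
}

// Base64-encode raw bytes into a data: URL.
function toDataUrl(bytes: Uint8Array, mimeType: string): string {
  const binary = Array.from(bytes, (b) => String.fromCharCode(b)).join("");
  return `data:${mimeType};base64,${btoa(binary)}`;
}

// Rewrite first, then fetch, then inline.
async function inlineImage(imageUrl: string): Promise<string> {
  const res = await fetch(squareVariant(imageUrl, 256)); // 256px is an assumption
  if (!res.ok) throw new Error(`Image fetch failed: ${res.status}`);
  const mimeType = res.headers.get("content-type") ?? "application/octet-stream";
  return toDataUrl(new Uint8Array(await res.arrayBuffer()), mimeType);
}
```

Inlined images count toward the tool-result size, so see `references/payload-budgeting.md` before inlining many of them.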

**Follow host theme.** Read `app.getHostContext()?.theme` after `connect()`, and use `app.onhostcontextchanged` for live updates. Toggle a `.dark` class on `<html>`, keep colors in CSS custom properties with a `:root.dark {}` override block, and set `color-scheme`. Disable `mix-blend-mode: multiply` in dark mode, where it makes images vanish.
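
A minimal sketch of the wiring. The interfaces are assumed slices of `App` and of `document.documentElement`, the helper names are hypothetical, and the guard assumes a context update may omit `theme`.

```typescript
type ThemeContext = { theme?: "light" | "dark" };

// Assumed subset of the <html> element.
interface ThemeRoot {
  classList: { toggle(token: string, force: boolean): unknown };
  style: { colorScheme: string };
}

// Assumed subset of `App`.
interface ThemedApp {
  connect(): Promise<unknown>;
  getHostContext(): ThemeContext | undefined;
  onhostcontextchanged?: (ctx: ThemeContext) => void;
}

function applyTheme(rootEl: ThemeRoot, ctx?: ThemeContext): void {
  const theme = ctx?.theme;
  if (!theme) return; // assumption: updates without `theme` leave it unchanged
  rootEl.classList.toggle("dark", theme === "dark");
  rootEl.style.colorScheme = theme;
}

// Register the handler before connecting; read the initial theme after.
async function connectWithTheme(app: ThemedApp, rootEl: ThemeRoot): Promise<void> {
  app.onhostcontextchanged = (ctx) => applyTheme(rootEl, ctx);
  await app.connect();
  applyTheme(rootEl, app.getHostContext());
}
```

In the widget, `await connectWithTheme(app, document.documentElement)` would take the place of the bare `connect()` call.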

---

## Testing

**Claude Desktop** — current builds still require the `command`/`args` config shape (no native `"type": "http"`). Wrap with `mcp-remote` and force `http-only` transport so the SSE probe doesn't swallow widget-capability negotiation:

```json
{
  "mcpServers": {
    "my-server": {
      "command": "npx",
      "args": ["-y", "mcp-remote", "http://localhost:3000/mcp",
               "--allow-http", "--transport", "http-only"]
    }
  }
}
```

Desktop caches UI resources aggressively. After editing widget HTML, **fully quit** (⌘Q / Alt+F4, not window-close) and relaunch to force a cold resource re-fetch.

**Headless JSON-RPC loop** — fast iteration without clicking through Desktop:

```bash
# test.jsonl — one JSON-RPC message per line
{"jsonrpc":"2.0","id":1,"method":"initialize","params":{"protocolVersion":"2025-06-18","capabilities":{},"clientInfo":{"name":"t","version":"0"}}}
{"jsonrpc":"2.0","method":"notifications/initialized"}
{"jsonrpc":"2.0","id":2,"method":"tools/list"}
{"jsonrpc":"2.0","id":3,"method":"tools/call","params":{"name":"your_tool","arguments":{...}}}

(cat test.jsonl; sleep 10) | npx mcp-remote http://localhost:3000/mcp --allow-http
```

The `sleep` keeps stdin open long enough to collect all responses. Parse the jsonl output with `jq` or a Python one-liner.
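
To assert on the output from a test script instead, a minimal sketch in TypeScript can index responses by `id`. `indexResponses` is a hypothetical helper, and it assumes any line not starting with `{` is noise to skip.

```typescript
interface RpcResponse {
  id: number | string;
  result?: unknown;
  error?: { code: number; message: string };
}

// Hypothetical helper: map JSON-RPC response ids to their messages.
function indexResponses(output: string): Map<number | string, RpcResponse> {
  const byId = new Map<number | string, RpcResponse>();
  for (const line of output.split("\n")) {
    if (!line.trim().startsWith("{")) continue; // assumption: not JSON-RPC
    const msg = JSON.parse(line);
    // Responses carry an id and no method; requests and notifications have a method.
    if (msg.id !== undefined && msg.method === undefined) byId.set(msg.id, msg);
  }
  return byId;
}
```

With the messages in `test.jsonl`, `indexResponses(output).get(2)` would be the `tools/list` response.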

**Widget dev loop** — avoid the ⌘Q-relaunch cycle entirely by serving the inlined widget HTML at a plain GET route with a fake `ExtApps` shim that fires `ontoolresult` from a query param:

```ts
app.get("/widget-preview", (_req, res) => {
  const shim = `globalThis.ExtApps={applyHostStyleVariables:()=>{},App:class{
    constructor(){this.h={}} ontoolresult;onhostcontextchanged;
    async connect(){const p=new URLSearchParams(location.search).get("payload");
      if(p)this.ontoolresult?.({content:[{type:"text",text:p}]});}
    getHostContext(){return{theme:"light"}}
    sendMessage(m){console.log("sendMessage",m)} updateModelContext(){}
    callServerTool(){return Promise.resolve({content:[]})} openLink(){} downloadFile(){}
  }};`;
  res.type("html").send(widgetHtml.replace("/*__EXT_APPS_BUNDLE__*/", shim));
});
```

Open `http://localhost:3000/widget-preview?payload={"rows":[...]}` in a normal browser tab and iterate with ordinary devtools.
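
A hand-typed URL breaks once the payload contains `&` or `#`. A minimal sketch that encodes it instead; `previewUrl` and the sample contact are hypothetical.

```typescript
// Hypothetical helper: URLSearchParams handles the percent-encoding.
function previewUrl(payload: unknown, base = "http://localhost:3000"): string {
  const url = new URL("/widget-preview", base);
  url.searchParams.set("payload", JSON.stringify(payload));
  return url.toString();
}

// Hypothetical sample matching the picker's array-of-contacts shape.
const previewLink = previewUrl([{ id: "1", name: "R&D #1", email: "rd@example.com" }]);
console.log(previewLink);
```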

**Host fallback** — use a host without the apps surface (or MCP Inspector) and confirm the tool's text content degrades gracefully.

**CSP debugging** — open the iframe's own devtools console. CSP violations are the #1 reason widgets silently fail (blank rectangle, no error in the main console). See `references/iframe-sandbox.md`.

---

## Reference files

- `references/iframe-sandbox.md` — CSP/sandbox constraints, the bundle-inlining pattern, image handling, host theming
- `references/widget-templates.md` — reusable HTML scaffolds for picker / confirm / progress / display
- `references/apps-sdk-messages.md` — the `App` class API: widget ↔ host ↔ server messaging, lifecycle & supersession
- `references/payload-budgeting.md` — host tool-result size caps, prune-then-truncate, heavy assets via `callServerTool`
- `references/abuse-protection.md` — Anthropic egress CIDRs, tiered rate limiting, `trust proxy`, response caching
- `references/directory-checklist.md` — pre-flight for connector-directory submission
