# Abuse protection for authless hosted servers

An authless StreamableHTTP server is reachable by anything on the internet.
There are three resources to protect: your compute, any upstream API quota
your tools consume, and egress bandwidth for large `callServerTool` payloads.

## You don't get a per-user identity

In authless mode there is no token, and the stateless transport issues no
session ID, so the source IP is the only identity signal left. Traffic from
claude.ai is proxied through Anthropic's egress, so every web user arrives
from the same small set of IP ranges:

```
160.79.104.0/21
153.61.216.0/21
2607:6bc0::/48
```

(See https://platform.claude.com/docs/en/api/ip-addresses for the published list.)

Claude Desktop, Claude Code, and other hosts connect **directly from the
user's machine**, so those *do* have distinct per-user IPs. Per-IP limiting
therefore works for direct-connect clients; for claude.ai you can only limit
the aggregate Anthropic pool. If true per-user limits matter, that's the
trigger to add OAuth.
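
A minimal sketch of what identity you can derive from the IP alone, assuming
a Node runtime (it uses `BlockList` and `isIP` from `node:net` as a plain CIDR
matcher). `clientKey` is a hypothetical helper name, not an SDK function.

```ts
import { BlockList, isIP } from "node:net";

const ANTHROPIC_CIDRS = ["160.79.104.0/21", "153.61.216.0/21", "2607:6bc0::/48"];

// Despite its name, BlockList blocks nothing here; it only answers "in range?".
const anthropicRanges = new BlockList();
for (const cidr of ANTHROPIC_CIDRS) {
  const [subnet, prefix] = cidr.split("/");
  anthropicRanges.addSubnet(subnet, Number(prefix), isIP(subnet) === 6 ? "ipv6" : "ipv4");
}

// Hypothetical helper: one shared key for claude.ai, one key per IP otherwise.
function clientKey(ip: string): string {
  // Dual-stack sockets can report IPv4 peers as "::ffff:a.b.c.d"; unwrap them.
  const addr = ip.replace(/^::ffff:(?=\d+\.)/i, "");
  const family = isIP(addr); // 4, 6, or 0 when not an IP address
  if (family !== 0 && anthropicRanges.check(addr, family === 6 ? "ipv6" : "ipv4")) {
    return "anthropic";
  }
  return `ip:${addr}`;
}
```

Two different claude.ai users both map to `"anthropic"`, which is why only the
aggregate pool can be limited. Direct clients behind the same NAT also share a
key, so "per-IP" only approximates "per-user".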

## Tiered token bucket (per-replica backstop)

```ts
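const ANTHROPIC_CIDRS = ["160.79.104.0/21", "153.61.216.0/21", "2607:6bc0::/48"];
// capacity = maximum burst; refillPerSec = sustained requests per second.
const TIERS = {
  anthropic: { capacity: 600, refillPerSec: 100 }, // one pool shared by all claude.ai users
  other:     { capacity: 30,  refillPerSec: 2   }, // one bucket per IP
};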
```

Match `req.ip` against the CIDRs, pick a bucket (`"anthropic"` or
`"ip:<addr>"`), and return 429 with a `Retry-After` header when the bucket is
empty. Each replica keeps its own buckets, so this is only a per-replica
backstop. Cross-replica enforcement belongs at the edge (Cloudflare, Cloud
Armor), which keeps the containers stateless.
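
One way to implement the bucket itself, using the tier values above. This is a
sketch assuming each request costs one token; `take`, `sweep`, and `tierFor`
are hypothetical names.

```ts
type Tier = { capacity: number; refillPerSec: number };
type Bucket = { tokens: number; updatedMs: number };

const TIERS: Record<"anthropic" | "other", Tier> = {
  anthropic: { capacity: 600, refillPerSec: 100 },
  other: { capacity: 30, refillPerSec: 2 },
};
const buckets = new Map<string, Bucket>();

// Hypothetical helper: key is "anthropic" or "ip:<addr>".
const tierFor = (key: string): Tier =>
  key === "anthropic" ? TIERS.anthropic : TIERS.other;

// Hypothetical helper. Assumption: every request costs exactly one token.
function take(key: string, nowMs: number = Date.now()) {
  const tier = tierFor(key);
  const bucket = buckets.get(key) ?? { tokens: tier.capacity, updatedMs: nowMs };
  // Refill lazily from elapsed time, capped at capacity.
  const elapsedSec = Math.max(0, nowMs - bucket.updatedMs) / 1000;
  bucket.tokens = Math.min(tier.capacity, bucket.tokens + elapsedSec * tier.refillPerSec);
  bucket.updatedMs = nowMs;
  buckets.set(key, bucket);

  if (bucket.tokens >= 1) {
    bucket.tokens -= 1;
    return { allowed: true, retryAfterSec: 0 };
  }
  // Retry-After takes whole seconds, so round up the wait for one token.
  const retryAfterSec = Math.ceil((1 - bucket.tokens) / tier.refillPerSec);
  return { allowed: false, retryAfterSec };
}

// Hypothetical helper: drop buckets that have refilled, since a full bucket
// behaves the same as a missing one. Call it on a timer to bound memory.
function sweep(nowMs: number = Date.now()): void {
  buckets.forEach((bucket, key) => {
    const tier = tierFor(key);
    const refill = ((nowMs - bucket.updatedMs) / 1000) * tier.refillPerSec;
    if (bucket.tokens + refill >= tier.capacity) buckets.delete(key);
  });
}
```

In an Express middleware, a denied result would become
`res.set("Retry-After", String(retryAfterSec)).sendStatus(429)`. With, say,
three replicas behind a load balancer, one IP could burst to 3 × 30 = 90
requests and sustain 3 × 2 = 6 per second.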

## `trust proxy` must match your topology

In Express, `req.ip` honours `X-Forwarded-For` only if
`app.set('trust proxy', N)` is set. `true` trusts every hop and takes the
leftmost entry, which the client controls: anyone can send
`X-Forwarded-For: 160.79.108.42` and claim the Anthropic tier. Set it to the
exact number of trusted hops (e.g. `1` behind a single LB, `2` behind
Cloudflare → origin LB), and **never use `true` in production**.
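
A simplified model of how a hop count selects the client address, to show why
the number matters. `resolveIp` is a hypothetical stand-in for Express's own
logic, the addresses other than `160.79.108.42` are made up, and it assumes
each proxy appends exactly one entry to `X-Forwarded-For`.

```ts
// Hypothetical model of hop-count resolution, not Express source code.
function resolveIp(socketAddr: string, xff: string, trust: number | true): string {
  const forwarded = xff.split(",").map((s) => s.trim()).filter(Boolean);
  // Nearest hop first: the socket peer, then X-Forwarded-For right to left.
  const chain = [socketAddr, ...forwarded.reverse()];
  const last = chain.length - 1;
  // Skip the trusted hops; `true` skips all the way to the leftmost entry.
  return chain[trust === true ? last : Math.min(trust, last)];
}

// Assumed scenario: 203.0.113.9 spoofs the header, then one LB at 10.0.0.2
// appends the address it actually saw.
const lb = "10.0.0.2";
const xff = "160.79.108.42, 203.0.113.9";

console.log(resolveIp(lb, xff, 0));    // 10.0.0.2 (every client looks like the LB)
console.log(resolveIp(lb, xff, 1));    // 203.0.113.9 (the real client)
console.log(resolveIp(lb, xff, 2));    // 160.79.108.42 (spoofed)
console.log(resolveIp(lb, xff, true)); // 160.79.108.42 (spoofed)
```

Overcounting by one hop is as exploitable as `true`, and undercounting
collapses all clients into one bucket. Log the raw header once in each
environment to confirm how many entries your proxies really add.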

## Hard-allowlisting Anthropic IPs is a product decision

Blocking everything outside these ranges locks out Desktop, Claude Code,
and every other MCP host. Use the CIDRs to **tier** rate limits, not to gate
access, unless claude.ai-only is an explicit goal.
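
To keep that decision visible in code review, one option is to make gating an
explicit opt-in. The `AccessMode` setting and `route` helper in this sketch are
hypothetical, and the CIDR match is assumed to happen upstream of it.

```ts
// Hypothetical setting: "tier" serves every host, "gate" serves claude.ai only.
type AccessMode = "tier" | "gate";
type Outcome = "anthropic-pool" | "per-ip-bucket" | "deny";

// Hypothetical helper. Assumption: isAnthropic is the result of the CIDR match.
function route(isAnthropic: boolean, mode: AccessMode = "tier"): Outcome {
  if (isAnthropic) return "anthropic-pool";
  // Desktop, Claude Code, and other MCP hosts reach this line.
  return mode === "gate" ? "deny" : "per-ip-bucket";
}
```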

## Cache upstream responses

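For tools that wrap a third-party API, an in-process LRU keyed on the
normalized query (TTL in hours, no secrets in the key) is the primary cost
control. Repeat queries cost nothing upstream, and caching the in-flight
request rather than only the finished response also absorbs a thundering herd
of identical concurrent calls. Rate limits are the safety net, not the first
line of defence.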
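
A minimal sketch of such a cache, using `Map` insertion order as the LRU
order. `cached` is a hypothetical helper, the 500-entry and 6-hour defaults
are placeholders, and the normalization assumes the upstream API ignores case
and extra whitespace.

```ts
type Entry<T> = { value: Promise<T>; expiresMs: number };

// Hypothetical helper: wraps an upstream call in an LRU + TTL cache.
function cached<T>(
  upstream: (query: string) => Promise<T>,
  maxEntries = 500, // assumed placeholder
  ttlMs = 6 * 60 * 60 * 1000, // assumed placeholder: 6 hours
  now: () => number = Date.now,
): (query: string) => Promise<T> {
  const entries = new Map<string, Entry<T>>();

  return (query) => {
    // Assumption: upstream results do not depend on case or spacing.
    const key = query.trim().toLowerCase().replace(/\s+/g, " ");

    // Delete and re-insert so a hit moves to the most-recent end of the Map.
    const hit = entries.get(key);
    entries.delete(key);
    if (hit && hit.expiresMs > now()) {
      entries.set(key, hit);
      return hit.value;
    }

    // Store the promise, so concurrent callers share one upstream request.
    const entry: Entry<T> = { value: upstream(key), expiresMs: now() + ttlMs };
    // Do not keep failures around for the whole TTL.
    entry.value.catch(() => {
      if (entries.get(key) === entry) entries.delete(key);
    });
    entries.set(key, entry);

    // The first key in insertion order is the least recently used.
    if (entries.size > maxEntries) {
      entries.delete(entries.keys().next().value as string);
    }
    return entry.value;
  };
}
```

API credentials stay inside the `upstream` closure and never enter the key.
The cache is in-process, so each replica warms its own copy.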
