# ext-apps messaging — widget ↔ host ↔ server

The `@modelcontextprotocol/ext-apps` package provides the `App` class (browser side) and the `registerAppTool`/`registerAppResource` helpers (server side). Messages flow in both directions, and the channel stays open for as long as the widget's iframe is mounted.

## Construction

```js
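// Bundle or inline this dependency; a CDN import is blocked (see `iframe-sandbox.md`)
import { App } from "@modelcontextprotocol/ext-apps";

const app = new App(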
  { name: "MyWidget", version: "1.0.0" },
  {},                       // capabilities
  { autoResize: true },     // options
);
```

`autoResize: true` wires a `ResizeObserver` that emits `ui/notifications/size-changed` so the host iframe height tracks your rendered content. Without it the frame is fixed-height and tall renders get clipped — set it for any widget whose height depends on data.

---

## Widget → Host

### `app.sendMessage({ role, content })`

Inject a visible message into the conversation. This is how user actions become conversation turns.

```js
app.sendMessage({
  role: "user",
  content: [{ type: "text", text: "User selected order #1234" }],
});
```

The message appears in chat and Claude responds to it. Use `role: "user"` — the widget speaks on the user's behalf.

### `app.updateModelContext({ content })`

Update Claude's context **silently** — no visible message. Use for state that informs but doesn't warrant a chat bubble.

```js
app.updateModelContext({
  content: [{ type: "text", text: "Currently viewing: orders from last 30 days" }],
});
```
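
One way to split events between the two calls is to send browsing state silently and reserve visible messages for decisions. A minimal sketch; `createReporter`, `asText`, and the two event names are hypothetical.

```js
// Wraps a string in the content-array shape both calls take
const asText = (text) => [{ type: "text", text }];

// Hypothetical helper: routes widget events to the silent or the visible channel
function createReporter(app) {
  let lastFilter;
  return {
    // Browsing state: silent, and skipped when nothing changed
    filterChanged(filter) {
      if (filter === lastFilter) return;
      lastFilter = filter;
      app.updateModelContext({ content: asText(`Currently viewing: ${filter}`) });
    },
    // A decision: visible, so Claude responds to it
    orderSelected(id) {
      app.sendMessage({ role: "user", content: asText(`User selected order #${id}`) });
    },
  };
}
```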

### `app.callServerTool({ name, arguments })`

Call a tool on your MCP server directly, bypassing Claude. Returns the tool result.

```js
const result = await app.callServerTool({
  name: "fetch_order_details",
  arguments: { orderId: "1234" },
});
```

Use for data fetches that don't need Claude's reasoning — pagination, detail lookups, refreshes.
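
A cursor-based pager might look like this, assuming a hypothetical `list_orders` tool that accepts an optional `cursor` and returns JSON text shaped as `{ orders, nextCursor }`. `createPager` is also a hypothetical name.

```js
// Hypothetical pager over an assumed `list_orders` tool returning { orders, nextCursor }
function createPager(app) {
  let cursor;
  let done = false;
  return async function nextPage() {
    if (done) return [];
    const result = await app.callServerTool({
      name: "list_orders",
      arguments: cursor === undefined ? {} : { cursor },
    });
    const text = result.content.find((c) => c.type === "text")?.text;
    // A failed tool call can resolve with `isError: true` instead of rejecting
    if (result.isError || text === undefined) {
      throw new Error(text ?? "list_orders returned no text content");
    }
    const page = JSON.parse(text);
    cursor = page.nextCursor;
    done = cursor == null; // no cursor means this was the last page
    return page.orders;
  };
}
```

Call the returned function from a "Load more" button; no conversation turn is created.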

### `app.openLink({ url })`

Open a URL in a new browser tab, host-mediated. **Required** for any outbound navigation — the iframe sandbox blocks `window.open()` and `<a target="_blank">`.

```js
await app.openLink({ url: "https://example.com/cart" });
```

For anchors in rendered HTML, intercept the click:

```js
card.querySelector("a").addEventListener("click", (e) => {
  e.preventDefault();
  app.openLink({ url: e.currentTarget.href });
});
```
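
When a container holds many links or gets re-rendered, a single delegated listener avoids rebinding each anchor. A minimal sketch; `interceptLinks` is a hypothetical name, and forwarding only `http:`/`https:` URLs is a design choice here, not a stated host rule.

```js
// Hypothetical helper: one listener on `root` covers current and future anchors
function interceptLinks(root, app) {
  root.addEventListener("click", (e) => {
    const anchor = e.target.closest("a[href]");
    if (!anchor) return;
    // Leave in-page fragment links to the browser
    if (anchor.getAttribute("href").startsWith("#")) return;
    e.preventDefault();
    // Assumed policy: drop other schemes such as javascript:
    if (anchor.protocol === "https:" || anchor.protocol === "http:") {
      app.openLink({ url: anchor.href });
    }
  });
}
```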

### `app.downloadFile({ name, mimeType, content })`

Host-mediated download (sandbox blocks direct `<a download>`). `content` is a base64 string.

```js
const csv = rows.map((r) => Object.values(r).join(",")).join("\n");
app.downloadFile({
  name: "export.csv",
  mimeType: "text/csv",
  content: btoa(unescape(encodeURIComponent(csv))),
});
```

### `app.requestDisplayMode({ mode })`

Ask the host to switch the widget between `"inline"`, `"pip"`, or `"fullscreen"`. Check `getHostContext().availableDisplayModes` first; hide the control if the mode isn't offered. The host responds by firing `onhostcontextchanged` with new `displayMode` and `containerDimensions` — re-render at the new size.

```js
if (app.getHostContext()?.availableDisplayModes?.includes("fullscreen")) {
  expandBtn.hidden = false;
  expandBtn.onclick = () => app.requestDisplayMode({ mode: "fullscreen" });
}
```
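
To let the same button collapse the widget again, its label and target can follow the host's current `displayMode`. A sketch; `createExpandToggle` and `render` are hypothetical.

```js
// Hypothetical helper; call it after connect() so getHostContext() is populated
function createExpandToggle(app, btn, render) {
  let ctx = app.getHostContext() ?? {};
  const sync = () => {
    const target = ctx.displayMode === "fullscreen" ? "inline" : "fullscreen";
    btn.hidden = !ctx.availableDisplayModes?.includes(target);
    btn.textContent = target === "fullscreen" ? "Expand" : "Collapse";
    btn.onclick = () => app.requestDisplayMode({ mode: target });
  };
  sync();
  // Re-read the host context on each change
  return () => {
    ctx = app.getHostContext() ?? {};
    sync();
    render(ctx.containerDimensions);
  };
}
```

Call the returned function from your `onhostcontextchanged` handler. The button changes only once the host confirms the new mode, so an ignored request leaves it accurate.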

---

## Host → Widget

### `app.ontoolresult = ({ content }) => {...}`

Fires when the tool handler's return value is piped to the widget. This is the primary data-in path.

```js
app.ontoolresult = ({ content }) => {
  const data = JSON.parse(content[0].text);
  renderUI(data);
};
```

**Set this BEFORE `await app.connect()`** — the result may arrive immediately after connection.
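
`content[0].text` throws or misparses if the tool failed, returned no text block, or returned non-JSON text. A more defensive parse could look like this; `parseToolResult` is a hypothetical helper, and it assumes the result's `isError` flag is forwarded to the widget.

```js
// Hypothetical helper: returns { data } on success or { error } for the UI to display
function parseToolResult({ content = [], isError }) {
  const text = content.find((c) => c.type === "text")?.text;
  if (isError) return { error: text ?? "Tool call failed" }; // assumes isError is forwarded
  if (text === undefined) return { error: "Result had no text content" };
  try {
    return { data: JSON.parse(text) };
  } catch {
    return { error: "Result was not valid JSON" };
  }
}
```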

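### `app.ontoolinput = ({ arguments: args }) => {...}`

Fires with the arguments Claude passed to the tool. Useful if the widget needs to know what was asked for (e.g., to highlight the search term). Rename the field when destructuring: `arguments` can't be used as a binding name in module (strict-mode) code.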
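
For the search-term case, a minimal sketch that stores the query and splits text into highlightable segments. The `query` argument and the `trackQuery` / `splitOnTerm` helpers are hypothetical.

```js
// Hypothetical: assumes the tool takes a string argument named `query`
function trackQuery(app) {
  const state = { query: "" };
  app.ontoolinput = ({ arguments: args }) => {
    state.query = args?.query ?? "";
  };
  return state;
}

// Splits text into { text, match } segments, matching `term` case-insensitively
function splitOnTerm(text, term) {
  if (!term) return [{ text, match: false }];
  const escaped = term.replace(/[.*+?^${}()|[\]\\]/g, "\\$&"); // treat the term literally
  return text
    .split(new RegExp(`(${escaped})`, "i")) // the capture group puts matches at odd indices
    .map((part, i) => ({ text: part, match: i % 2 === 1 }))
    .filter((seg) => seg.text !== "");
}
```

Render each segment with `textContent` (matches inside a `<mark>`) rather than building an HTML string, so tool data can't inject markup.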

### `app.ontoolinputpartial = ({ arguments: args }) => {...}` / `app.ontoolcancelled = () => {...}`

`ontoolinputpartial` fires while Claude is still streaming arguments. Use it to show a skeleton (`Preparing: <title>…`) before the result lands. `ontoolcancelled` fires if the call is aborted; clear the skeleton there.
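
A minimal sketch of that flow, assuming the tool has a `title` argument. `wireSkeleton` is a hypothetical name.

```js
// Hypothetical helper: `el` is the placeholder element shown before the result lands
function wireSkeleton(app, el) {
  const clear = () => {
    el.hidden = true;
    el.textContent = "";
  };
  app.ontoolinputpartial = ({ arguments: args }) => {
    el.hidden = false;
    // `title` (assumed argument) may not have streamed in yet
    el.textContent = args?.title ? `Preparing: ${args.title}…` : "Preparing…";
  };
  app.ontoolcancelled = clear;
  return clear; // also call this from ontoolresult
}
```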

### `app.getHostContext()` / `app.onhostcontextchanged = (ctx) => {...}`

Read and subscribe to host context. Call `getHostContext()` **after** `connect()`. Subscribe for live updates (user toggles dark mode, expands to fullscreen).

| `ctx.` field | Use |
|---|---|
| `theme` | `"light"` / `"dark"` — toggle a `.dark` class |
| `styles.variables` | Host CSS tokens — pass to `applyHostStyleVariables()` so colors/fonts match host chrome |
| `displayMode` / `availableDisplayModes` | Current mode and which `requestDisplayMode` targets are valid |
| `containerDimensions.{maxHeight,width}` | Size your render to this instead of hard-coded px |
| `deviceCapabilities.touch` | Switch hover-only affordances to tap (`pointerdown`) |
| `safeAreaInsets` | Padding for notches / composer overlay |

```js
const applyTheme = (t) =>
  document.documentElement.classList.toggle("dark", t === "dark");

app.onhostcontextchanged = (ctx) => applyTheme(ctx.theme);
await app.connect();
applyTheme(app.getHostContext()?.theme);
```

Keep colors in CSS custom properties with a `:root.dark {}` override block. Set `color-scheme: light` on `:root` and `color-scheme: dark` in the override so native form controls follow the theme.
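
The sizing fields in the table can be mapped to inline styles in one place. A sketch assuming `safeAreaInsets` is `{ top, right, bottom, left }` and all dimensions are pixel numbers; `layoutFromContext` is hypothetical.

```js
// Hypothetical helper: pass the full (merged) host context, not a partial update
function layoutFromContext(ctx = {}) {
  // Assumed shape: pixel values per edge
  const { top = 0, right = 0, bottom = 0, left = 0 } = ctx.safeAreaInsets ?? {};
  const { maxHeight, width } = ctx.containerDimensions ?? {};
  const px = (n) => (n === undefined ? "" : `${n}px`); // "" clears the inline style
  return {
    touch: Boolean(ctx.deviceCapabilities?.touch),
    style: {
      boxSizing: "border-box", // keep the inset padding inside `width`
      padding: `${top}px ${right}px ${bottom}px ${left}px`,
      maxHeight: px(maxHeight),
      width: px(width),
    },
  };
}
```

Apply it with `Object.assign(root.style, layout.style)`, where `root` is your widget's container element, and use `layout.touch` to pick tap or hover affordances.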

---

## Server → Widget (progress)

For long-running operations, emit progress notifications. The client sends a `progressToken` in the request's `_meta`; the server emits against it.

```typescript
// Tool handler callback; `steps` is your own array of { name, run } work items
async ({ query }, extra) => {
  const token = extra._meta?.progressToken;
  for (let i = 0; i < steps.length; i++) {
    if (token !== undefined) {
      await extra.sendNotification({
        method: "notifications/progress",
        params: { progressToken: token, progress: i, total: steps.length, message: steps[i].name },
      });
    }
    await steps[i].run();
  }
  return { content: [{ type: "text", text: "Complete" }] };
}
```

`extra` is a `RequestHandlerExtra`. It has no `notify` member to destructure; send progress through `extra.sendNotification`.
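
If several tools report progress, the token check can be factored out. This variant reports after each step finishes, so the last notification has `progress` equal to `total`. `progressReporter` and `runSteps` are hypothetical helpers.

```js
// Hypothetical helper: a no-op when the client didn't send a progressToken
function progressReporter(extra, total) {
  const token = extra._meta?.progressToken;
  let progress = 0;
  return async (message) => {
    if (token === undefined) return;
    progress += 1; // progress must increase with each notification
    await extra.sendNotification({
      method: "notifications/progress",
      params: { progressToken: token, progress, total, message },
    });
  };
}

// Runs each { name, run } step in order and reports it once it completes
async function runSteps(steps, extra) {
  const report = progressReporter(extra, steps.length);
  for (const step of steps) {
    await step.run();
    await report(step.name);
  }
}
```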

---

## Lifecycle

1. Claude calls a tool whose definition declares `_meta.ui.resourceUri`
2. Host fetches the resource (your HTML) and mounts a **fresh iframe** for this call
3. Widget script runs, sets handlers, calls `await app.connect()`
4. Host pipes the tool's return value → `ontoolresult` fires
5. Widget renders, user interacts
6. Widget calls `sendMessage` / `updateModelContext` / `callServerTool` as needed
7. Iframe persists in the transcript; **the next call to the same tool mounts another iframe** alongside it

There's no explicit "submit and close" — each instance is long-lived, but instances are not reused across calls.
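
The ordering in steps 3 to 5 can be sketched as a single startup function. `startWidget` and the `ui` object (with `render` and `applyTheme`) are hypothetical.

```js
// Hypothetical bootstrap; runs once per iframe, so its state is per tool call
async function startWidget(app, ui) {
  // Handlers first: the result may arrive as soon as the connection is up
  app.ontoolresult = ({ content }) => ui.render(JSON.parse(content[0].text));
  app.onhostcontextchanged = (ctx) => {
    if (ctx.theme) ui.applyTheme(ctx.theme);
  };

  await app.connect();

  // Read host context only after connect()
  ui.applyTheme(app.getHostContext()?.theme);
}
```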

### Supersession

Because earlier instances stay mounted, a click on a stale widget can still call `sendMessage` after a newer one has rendered. Detect this with a `BroadcastChannel` (which only connects same-origin contexts) and make older instances inert:

```js
let superseded = false;
const seq = Date.now() + Math.random();
const bc = new BroadcastChannel("my-widget");
bc.onmessage = (e) => {
  if (e.data?.seq > seq) {
    superseded = true;
    document.body.classList.add("superseded"); // opacity:.45; pointer-events:none
  }
};
bc.postMessage({ seq });

// Guard outbound calls:
function safeSend(msg) {
  if (!superseded) app.sendMessage(msg);
}
```
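
A `Date.now()` sequence tracks mount order, which may not match call order if several iframes mount at once. One possible variant takes `seq` from the tool result (for example, a server-side timestamp, which is an assumption about your payload) and has the newest instance answer older ones that announce late. `joinSupersession` is a hypothetical name.

```js
// Hypothetical helper: `channel` is a BroadcastChannel, `seq` is assumed to come from the server
function joinSupersession(channel, seq, onSuperseded) {
  let superseded = false;
  channel.onmessage = (e) => {
    if (superseded) return; // inert instances stay quiet, which limits reply traffic
    const other = e.data?.seq;
    if (other > seq) {
      superseded = true;
      onSuperseded();
    } else if (other < seq) {
      channel.postMessage({ seq }); // tell a late-mounting older instance it is stale
    }
  };
  channel.postMessage({ seq });
  return () => superseded;
}
```

Call it from `ontoolresult` once `seq` is known, and check the returned function before each outbound call.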

---

## Sandbox & CSP gotchas

The iframe runs under both an HTML `sandbox` attribute **and** a restrictive Content-Security-Policy. The practical effect is that almost nothing external is allowed — widgets should be self-contained.

| Symptom | Cause | Fix |
|---|---|---|
| Widget is a blank rectangle, nothing renders | CDN `import` of ext-apps blocked (transitive SDK fetches) | **Inline** the `ext-apps/app-with-deps` bundle — see `iframe-sandbox.md` |
| Widget renders but JS doesn't run | Inline event handlers blocked | Use `addEventListener` — never `onclick="..."` in HTML |
| `eval` / `new Function` errors | `script-src` restriction | Don't use them; use `JSON.parse` for data |
| `fetch()` to your API fails | Cross-origin blocked | Route through `app.callServerTool()` instead |
| External CSS doesn't load | `style-src` restriction | Inline styles in a `<style>` tag |
| Fonts don't load | `font-src` restriction | Use system fonts (`font: 14px system-ui`) |
| External `<img src>` broken | CSP `img-src` + referrer hotlink blocking | Fetch server-side, inline as `data:` URL in the tool result payload |
| `window.open()` does nothing | Sandbox lacks `allow-popups` | Use `app.openLink({url})` |
| `<a target="_blank">` does nothing | Sandbox lacks `allow-popups` | Intercept click → `preventDefault()` → `app.openLink` |
| Edited HTML doesn't appear in Desktop | Desktop caches UI resources | Fully quit (⌘Q) + relaunch, not just window-close |

When in doubt, open the **iframe's own** devtools console (not the main app's) — CSP violations log there. See `iframe-sandbox.md` for the bundle-inlining pattern.
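
The external-image fix from the table might look like this on the server, assuming Node 18+ (global `fetch`). `toDataUrl` and the 200 KB cap are illustrative choices, not host limits.

```js
// Hypothetical server-side helper: fetches an image and returns it as a data: URL
async function toDataUrl(url, { fetchImpl = fetch, maxBytes = 200_000 } = {}) {
  const res = await fetchImpl(url);
  if (!res.ok) throw new Error(`Image fetch failed: ${res.status}`);

  // Drop parameters such as "; charset=..." from the media type
  const type = res.headers.get("content-type")?.split(";")[0].trim() ?? "";
  if (!type.startsWith("image/")) throw new Error(`Not an image: ${type}`);

  const bytes = Buffer.from(await res.arrayBuffer());
  // Assumed cap: base64 grows the payload by about a third
  if (bytes.length > maxBytes) throw new Error(`Image too large: ${bytes.length} bytes`);
  return `data:${type};base64,${bytes.toString("base64")}`;
}
```

Put the returned string in the tool result's JSON and assign it to `img.src` in the widget. If the URL comes from tool arguments, restrict it to hosts you trust before fetching.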
