# Connector-directory submission checklist

Run through this checklist before submitting a remote MCP app to the Claude
connector directory. Each item is a hard review criterion.

| Area | Requirement |
|---|---|
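| **Auth** | OAuth, with Dynamic Client Registration (DCR) or Client ID Metadata Documents (CIMD), or **`none`** (authless). Static bearer tokens are for private deployments only and prevent the connector from being listed. Authless is valid for public-data servers, where the server holds any upstream API keys. |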
| **Tool annotations** | Every tool sets `annotations.title` plus the relevant hints: `readOnlyHint: true` for fetch/search tools, `destructiveHint` / `idempotentHint` for writes, `openWorldHint: true` if the tool reaches an external system. |
| **Tool names** | ≤ 64 characters, in `snake_case` or `kebab-case`. |
| **Widget layout** | Inline height ≤ 500px, no nested scroll containers, 44pt minimum touch targets, WCAG AA contrast in both light and dark themes. |
| **Theming** | Set `html, body { background: transparent }`, include `<meta name="color-scheme" content="light dark">`, and adopt the host's CSS tokens via `applyHostStyleVariables`. |
| **External links** | Open links with `app.openLink`. Declare each origin (e.g. `https://api.example.com`) in the connector's *Allowed link URIs* so links to it skip the confirmation modal. |
| **Helper tools** | Widget-only tools (geometry/image fetchers) carry `_meta.ui.visibility: ["app"]` so they don't appear in Claude's tool list. |
| **Screenshots** | 3–5 PNGs, each ≥ 1000px wide, cropped to the app response only, with no prompt text in frame. |
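
The **Tool annotations**, **Tool names**, and **Helper tools** rows can be
checked locally before submitting. A minimal sketch, not the directory's own
review logic: `ToolDef`, `lintTool`, and both sample tools are hypothetical,
and treating any tool without `readOnlyHint: true` as a write is an assumption.

```typescript
interface ToolAnnotations {
  title?: string;
  readOnlyHint?: boolean;
  destructiveHint?: boolean;
  idempotentHint?: boolean;
  openWorldHint?: boolean;
}

// Hypothetical subset of a tool definition: only the fields reviewed here.
interface ToolDef {
  name: string;
  annotations?: ToolAnnotations;
  _meta?: { ui?: { visibility?: string[] } };
}

// Assumption: lowercase words joined by only underscores or only hyphens.
const TOOL_NAME = /^[a-z0-9]+(?:_[a-z0-9]+)*$|^[a-z0-9]+(?:-[a-z0-9]+)*$/;

// Hypothetical helper: returns one message per problem, empty when clean.
function lintTool(tool: ToolDef, widgetOnly = false): string[] {
  const problems: string[] = [];
  const a: ToolAnnotations = tool.annotations ?? {};

  if (tool.name.length > 64) problems.push("name exceeds 64 characters");
  if (!TOOL_NAME.test(tool.name)) problems.push("name is not snake/kebab case");
  if (!a.title) problems.push("missing annotations.title");

  // Assumption: a tool that is not read-only is a write and needs a write hint.
  const hasWriteHint =
    a.destructiveHint !== undefined || a.idempotentHint !== undefined;
  if (a.readOnlyHint !== true && !hasWriteHint) {
    problems.push("set readOnlyHint, or destructiveHint / idempotentHint");
  }

  // Widget-only tools must be visible to the app and nothing else.
  const visibility = tool._meta?.ui?.visibility ?? [];
  if (widgetOnly && !(visibility.length === 1 && visibility[0] === "app")) {
    problems.push('widget-only tool needs _meta.ui.visibility: ["app"]');
  }
  return problems;
}

// Hypothetical search tool that reaches an external system.
const searchPlaces: ToolDef = {
  name: "search_places",
  annotations: { title: "Search places", readOnlyHint: true, openWorldHint: true },
};

// Hypothetical widget-only helper, hidden from Claude's tool list.
const fetchGeometry: ToolDef = {
  name: "fetch_geometry",
  annotations: { title: "Fetch geometry", readOnlyHint: true },
  _meta: { ui: { visibility: ["app"] } },
};

console.log(lintTool(searchPlaces), lintTool(fetchGeometry, true));
```

The check cannot tell whether a tool reaches an external system, so
`openWorldHint` still needs a manual pass.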
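
For the contrast item under **Widget layout**, WCAG AA asks for at least 4.5:1
on normal-size text (3:1 on large text). A small sketch of the WCAG
contrast-ratio formula, assuming opaque `#rrggbb` colors; the helper names and
both background colors are hypothetical stand-ins for the host's real theme
values.

```typescript
// WCAG relative luminance of an opaque "#rrggbb" color.
function relativeLuminance(hex: string): number {
  const [r, g, b] = [1, 3, 5].map((i) => {
    const c = parseInt(hex.slice(i, i + 2), 16) / 255;
    // Convert the gamma-encoded sRGB channel to linear light.
    return c <= 0.04045 ? c / 12.92 : Math.pow((c + 0.055) / 1.055, 2.4);
  });
  return 0.2126 * r + 0.7152 * g + 0.0722 * b;
}

// Ratio of the lighter to the darker luminance, from 1 to 21.
function contrastRatio(fg: string, bg: string): number {
  const l1 = relativeLuminance(fg);
  const l2 = relativeLuminance(bg);
  return (Math.max(l1, l2) + 0.05) / (Math.min(l1, l2) + 0.05);
}

// AA threshold: 4.5:1 for normal text, 3:1 for large text.
function passesAA(fg: string, bg: string, largeText = false): boolean {
  return contrastRatio(fg, bg) >= (largeText ? 3 : 4.5);
}

// Hypothetical backgrounds: substitute the host's actual theme colors.
const lightBg = "#ffffff";
const darkBg = "#1a1a1a";

console.log(passesAA("#767676", lightBg)); // true
console.log(passesAA("#767676", darkBg)); // false
```

Because the widget background is transparent, text sits on the host's
background, so a hard-coded color can pass in one theme and fail in the other.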
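
The count, format, and width parts of the **Screenshots** row can be checked
from the file bytes, since a PNG stores its width in the `IHDR` chunk right
after the signature. One possible sketch; `pngWidth` and `checkScreenshots` are
hypothetical helpers, and the caller is assumed to load each file as a
`Uint8Array`.

```typescript
// Fixed 8-byte signature at the start of every PNG file.
const PNG_SIGNATURE = [137, 80, 78, 71, 13, 10, 26, 10];

// Hypothetical helper: width in pixels, or null if the bytes are not a PNG.
function pngWidth(bytes: Uint8Array): number | null {
  if (bytes.length < 24) return null;
  if (!PNG_SIGNATURE.every((b, i) => bytes[i] === b)) return null;
  // Offset 16 = signature (8) + chunk length (4) + chunk type (4); big-endian.
  const view = new DataView(bytes.buffer, bytes.byteOffset, bytes.byteLength);
  return view.getUint32(16);
}

// Hypothetical helper: returns one message per problem, empty when clean.
function checkScreenshots(files: Uint8Array[]): string[] {
  const problems: string[] = [];
  if (files.length < 3 || files.length > 5) {
    problems.push(`expected 3 to 5 screenshots, got ${files.length}`);
  }
  files.forEach((file, i) => {
    const width = pngWidth(file);
    if (width === null) problems.push(`file ${i} is not a PNG`);
    else if (width < 1000) problems.push(`file ${i} is only ${width}px wide`);
  });
  return problems;
}
```

Cropping and the no-prompt-text rule still need a visual check.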

See `abuse-protection.md` for rate-limit and IP-tiering guidance once the
authless endpoint is public.
