# Iframe sandbox constraints

MCP-app widgets run inside a sandboxed `<iframe>` in the host (Claude Desktop,
claude.ai). The sandbox and CSP attributes lock down what the widget can do.
Every item below was observed failing with a silent blank iframe until the
fix was applied — the error only appears in the iframe's own devtools console,
not the host's.

---

## Problem → fix table

| Symptom | Root cause | Fix |
|---|---|---|
| Widget renders as blank rectangle, no error | CSP `script-src` blocks fetching transitive `@modelcontextprotocol/sdk` deps from esm.sh | Inline the `ext-apps/app-with-deps` bundle into the HTML |
| `window.open()` does nothing | Sandbox lacks `allow-popups` | Use `app.openLink({ url })` |
| `<a target="_blank">` does nothing | Sandbox lacks `allow-popups` | `e.preventDefault()` + `app.openLink({ url })` on click |
| External `<img src>` broken | CSP `img-src` + referrer hotlink blocking | Fetch server-side, ship as `data:` URL in the tool result payload |
| Widget edits don't appear after server restart | Host caches UI resources | Fully quit the host (⌘Q / Alt+F4) and relaunch |
| Top-level `await` throws | Older iframe contexts don't support it | Wrap module body in an async IIFE |

---

## Inlining the ext-apps bundle

`@modelcontextprotocol/ext-apps` ships a self-contained browser build at the
`app-with-deps` export (~300KB). It's minified ESM ending in `export{…}`. An
inline `<script type="module">` block has no URL to import from, so rewrite the
export statement into a global assignment at build time:

```ts
import { readFileSync } from "node:fs";
import { createRequire } from "node:module";
const require = createRequire(import.meta.url);

const bundle = readFileSync(
  require.resolve("@modelcontextprotocol/ext-apps/app-with-deps"),
  "utf8",
).replace(/export\{([^}]+)\};?\s*$/, (_, body) =>
  "globalThis.ExtApps={" +
  body.split(",").map((pair) => {
    const [local, exported] = pair.split(" as ").map((s) => s.trim());
    return `${exported ?? local}:${local}`;
  }).join(",") + "};",
);

const widgetHtml = readFileSync("./widgets/widget.html", "utf8")
  .replace("/*__EXT_APPS_BUNDLE__*/", () => bundle);
```
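
If the regex stops matching (for example, a build that ends in a source-map
comment), `.replace` returns the bundle unchanged and `globalThis.ExtApps` is
never set. A minimal sketch of the same rewrite that fails loudly instead, run
on a toy input; `exportsToGlobal` and the sample bundle are hypothetical:

```js
// Hypothetical helper: same rewrite, but throws when the export tail is missing.
function exportsToGlobal(source) {
  const tail = /export\{([^}]+)\};?\s*$/;
  if (!tail.test(source)) throw new Error("bundle has no trailing export{…}");
  return source.replace(tail, (_, body) => {
    const props = body.split(",").map((pair) => {
      const [local, exported] = pair.split(" as ").map((s) => s.trim());
      return `${exported ?? local}:${local}`; // public name maps to minified name
    });
    return `globalThis.ExtApps={${props.join(",")}};`;
  });
}

// Hypothetical toy stand-in for the minified bundle.
console.log(exportsToGlobal("var a=1,b=2;export{a as App,b};"));
// → var a=1,b=2;globalThis.ExtApps={App:a,b:b};
```

Throwing here turns a blank iframe into an error on the server side, where it
is easy to see.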

Widget side:

```html
<script type="module">
/*__EXT_APPS_BUNDLE__*/
const { App } = globalThis.ExtApps;
(async () => {
  const app = new App({ name: "…", version: "…" }, {});
  // …
})();
</script>
```

Use the `() => bundle` replacer form rather than a bare string:
`String.prototype.replace` interprets `$…` sequences in a string replacement,
and the minified bundle is full of them.
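
A small sketch of the corruption, using a hypothetical one-line bundle that
contains `$$` and `$&`:

```js
const marker = "/*__EXT_APPS_BUNDLE__*/";
const fakeBundle = 'var $$=1,s="$&";'; // hypothetical minified code

// String form: `$$` collapses to `$` and `$&` expands to the matched marker.
const viaString = marker.replace(marker, fakeBundle);
// → var $=1,s="/*__EXT_APPS_BUNDLE__*/";

// Function form: the return value is inserted verbatim.
const viaFunction = marker.replace(marker, () => fakeBundle);
// → var $$=1,s="$&";
```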

---

## Outbound links

```js
// ✗ blocked
window.open(url, "_blank");
// ✗ blocked (HTML): <a href="…" target="_blank">…</a>

// ✓ host-mediated (call from an async function)
await app.openLink({ url });
```

Intercept anchor clicks:

```js
el.addEventListener("click", (e) => {
  e.preventDefault();
  app.openLink({ url: el.href });
});
```
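
For widgets that render links dynamically, one delegated listener avoids wiring
each anchor. A minimal sketch, assuming only absolute `http(s)` links should go
through the host; `interceptLinks` is a hypothetical helper:

```js
// Hypothetical helper: `root` is a container element, `app` is the App instance.
function interceptLinks(root, app) {
  root.addEventListener("click", (e) => {
    // Walk up from the clicked node (e.g. an icon inside the link) to its anchor.
    const anchor = e.target.closest?.("a[href]");
    if (!anchor) return;
    // Assumption: leave `#fragment` and relative links to the browser.
    const url = anchor.getAttribute("href");
    if (!/^https?:\/\//i.test(url)) return;
    e.preventDefault();
    app.openLink({ url });
  });
}
```

Call `interceptLinks(document.body, app)` once; anchors added later are covered
because clicks bubble up to the root.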

---

## External images

CSP `img-src` defaults (plus referrer-based hotlink protection on many CDNs)
stop `<img src="https://external-cdn/…">` from loading. Fetch the images
server-side in the tool handler and inline them as `data:` URLs:

```ts
// Returns undefined on a non-2xx response, network error, or 5 s timeout
async function toDataUrl(url: string): Promise<string | undefined> {
  try {
    const res = await fetch(url, { signal: AbortSignal.timeout(5000) });
    if (!res.ok) return undefined;
    const buf = Buffer.from(await res.arrayBuffer());
    const mime = res.headers.get("content-type") ?? "image/jpeg";
    return `data:${mime};base64,${buf.toString("base64")}`;
  } catch {
    return undefined;
  }
}

// in the tool handler: keep the original URL when inlining fails
const inlined = await Promise.all(
  items.map(async (it) =>
    it.thumb ? { ...it, thumb: await toDataUrl(it.thumb) ?? it.thumb } : it,
  ),
);
```
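
Base64 turns `n` bytes into `4 * ceil(n / 3)` characters, about a third more,
and all of it lands in the tool result. A sketch of a stricter encoding step
that skips non-image responses and oversized files; `encodeImage` and the
100 KB cap are assumptions, not a documented host limit:

```js
const MAX_BYTES = 100_000; // assumed cap, tune for your payload budget

// Hypothetical helper: returns a data: URL, or undefined if the input is unsuitable.
function encodeImage(bytes, contentType, maxBytes = MAX_BYTES) {
  // Drop parameters such as "; charset=binary" from the header value.
  const mime = (contentType ?? "").split(";")[0].trim().toLowerCase();
  if (!mime.startsWith("image/")) return undefined; // e.g. an HTML page sent with 200
  if (bytes.length > maxBytes) return undefined;
  return `data:${mime};base64,${Buffer.from(bytes).toString("base64")}`;
}

console.log(encodeImage(Buffer.from("abc"), "image/png"));
// → data:image/png;base64,YWJj
```

Unlike the `"image/jpeg"` default in `toDataUrl`, this version rejects a
response with no `content-type` header.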

Add `referrerpolicy="no-referrer"` on the `<img>` as a fallback for any URL
that could not be inlined. This only helps with referrer-based blocking; CSP
`img-src` still applies.
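
On the widget side, that fallback might look like this sketch; `createThumb`
is a hypothetical helper, and removing a failed image is an assumed design
choice:

```js
// Hypothetical helper: `doc` is the widget's `document`.
function createThumb(doc, src, alt) {
  const img = doc.createElement("img");
  img.className = "thumb";
  img.alt = alt;
  // Only remote URLs send a Referer header, so data: URLs need no policy.
  if (!src.startsWith("data:")) img.referrerPolicy = "no-referrer";
  // Assumption: no image looks better than a broken-image icon.
  img.onerror = () => img.remove();
  img.src = src;
  return img;
}
```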

---

## Theme & host styles

The host renders the iframe inside its own card chrome. Paint a **transparent** background and adopt the host's CSS tokens so the widget blends in across light/dark themes and across hosts.

```html
<meta name="color-scheme" content="light dark" />
```

```css
:root {
  --ink:  var(--color-text-primary,   #0f1111);
  --sub:  var(--color-text-secondary, #5a6270);
  --line: var(--color-border-default, #e3e6ea);
}
html, body { background: transparent; color: var(--ink); }
/* if .thumb uses multiply in light mode, reset it: multiply makes images vanish on dark */
:root.dark .thumb { mix-blend-mode: normal; }
```

```js
const { App, applyHostStyleVariables } = globalThis.ExtApps;

function applyHostContext(ctx) {
  document.documentElement.classList.toggle("dark", ctx?.theme === "dark");
  if (ctx?.styles?.variables) applyHostStyleVariables(ctx.styles.variables);
}
app.onhostcontextchanged = applyHostContext;
await app.connect();
applyHostContext(app.getHostContext());
```

`applyHostStyleVariables` writes the host's `--color-*` / `--font-*` / `--border-radius-*` tokens onto `:root`; the hex values above are fallbacks for hosts that don't supply them.
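
The effect can be approximated with `style.setProperty`, which is handy for previewing a theme outside a host. This is a sketch of the idea, not the library's implementation; `writeTokens` is a hypothetical helper:

```js
// Hypothetical helper: `style` is `document.documentElement.style`.
function writeTokens(style, variables) {
  for (const [name, value] of Object.entries(variables)) {
    // Skip tokens without a value so the `var(…, fallback)` default still applies.
    if (value !== undefined) style.setProperty(name, value);
  }
}
```

After `writeTokens(document.documentElement.style, { "--color-text-primary": "#f5f5f5" })` (an example color), `--ink` resolves to `#f5f5f5` while `--sub` and `--line` keep their fallbacks.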

---

## Debugging

The iframe has its own console. In Claude Desktop, open DevTools (View → Toggle
Developer Tools), then switch the context dropdown (top-left of the Console
tab) from "top" to the widget's iframe. CSP violations, uncaught exceptions,
and import errors all surface there; the host's main console stays silent.
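
During development it can be quicker to print those failures into the widget
itself. A minimal sketch using standard DOM events, assuming it runs in a
script placed before the module script; `installErrorReporter` and `report`
are hypothetical names:

```js
// Hypothetical helper: `target` is `window`, `report` receives one line per failure.
function installErrorReporter(target, report) {
  target.addEventListener("securitypolicyviolation", (e) =>
    report(`CSP ${e.effectiveDirective} blocked ${e.blockedURI}`),
  );
  // Capture phase also sees resource load errors, which don't bubble and carry no message.
  target.addEventListener(
    "error",
    (e) => report(e.message ?? `failed to load ${e.target?.src}`),
    { capture: true },
  );
  // Covers a rejected async IIFE.
  target.addEventListener("unhandledrejection", (e) =>
    report(`rejected: ${e.reason?.message ?? e.reason}`),
  );
}
```

For example, from a script inside `<body>`:
`installErrorReporter(window, (msg) => document.body.append(msg))`. It only
sees failures that happen after it runs, so the iframe console remains the
complete record.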
