# Payload budgeting

Hosts cap tool-result text: claude.ai and Claude Desktop at roughly
**150,000 characters**, Claude Code at ~25k tokens. When a tool result exceeds
the cap, the host substitutes a file-pointer string for your JSON. The widget
then receives non-JSON in `ontoolresult`, `JSON.parse` throws, and the user
sees something like *"Bad payload: SyntaxError: Unexpected token 'E'"*, with no
hint that size was the cause.
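
A minimal sketch of a widget-side guard that names size as a possible cause
instead of surfacing the raw `SyntaxError`. It assumes the payload is JSON in
`content[0].text`; `TextResult`, `Parsed`, and `parseToolResult` are
hypothetical names, not SDK exports.

```ts
// Hypothetical: only the slice of a tool result this helper reads.
type TextResult = { content?: Array<{ type: string; text?: string }> };

// Hypothetical: success carries the data, failure carries a displayable reason.
type Parsed = { ok: true; data: unknown } | { ok: false; reason: string };

function parseToolResult(result: TextResult): Parsed {
  const text = result.content?.[0]?.text;
  if (typeof text !== "string") {
    return { ok: false, reason: "Result has no text content" };
  }
  try {
    return { ok: true, data: JSON.parse(text) };
  } catch {
    // Echo the start of the text so a file-pointer string is recognizable.
    const head = text.slice(0, 80);
    return { ok: false, reason: `Non-JSON result, possibly over the host cap: ${head}` };
  }
}
```

A parse failure doesn't prove the cap was hit (the tool may have returned a
plain error message), so the reason says "possibly" and shows the text.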

## Symptom → cause

| Symptom | Likely cause |
|---|---|
| Widget shows a JSON parse error on `content[0].text` | Result over the host cap; host swapped in a file-pointer string |
| Works for one query, breaks for "all of X" | Row count × column count crossed the cap |
| Works in MCP Inspector, breaks in Desktop | Inspector has no cap; Desktop does |
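
Since Inspector won't reproduce the failure, one option is to imitate the cap
in a local test. This sketch assumes a hard cutoff at 150,000 characters (the
real limit is approximate). `simulateHostCap`, `survivesHost`, and the
placeholder text are hypothetical; the string a real host substitutes will
differ.

```ts
const HOST_CAP = 150_000; // assumption: the approximate cap, treated as exact

// Hypothetical stand-in for the host: oversized text becomes non-JSON.
function simulateHostCap(text: string, cap: number = HOST_CAP): string {
  return text.length > cap ? "Error: result too large (placeholder text)" : text;
}

// True if the payload still parses after passing through the simulated host.
function survivesHost(payload: unknown, cap: number = HOST_CAP): boolean {
  try {
    JSON.parse(simulateHostCap(JSON.stringify(payload), cap));
    return true;
  } catch {
    return false;
  }
}
```

Run it against your widest "all of X" query, since that is the result most
likely to cross the cap.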

## Strategy

Cap your own payload at ~130KB and degrade in order:

1. **Ship full rows** when `JSON.stringify(rows).length` is under the cap.
2. **Prune columns** to those the rendering spec actually references. Walk the
   spec for both `field: "..."` keys *and* `datum.X` / `datum['X']` inside
   expression strings — if the spec aliases a column via a `calculate`
   transform, the alias appears as `field:` but the source column only appears
   as `datum.X`, and dropping it leaves the widget with NaN.
3. **Truncate rows** as a last resort and include `{ truncated: N }` in the
   payload so the widget can label it.

```ts
const MAX = 130_000;
let out = rows;
if (JSON.stringify(out).length > MAX) {
  const keep = referencedFields(spec); // field: + datum.X refs
  out = rows.map((r) => pick(r, keep));
  if (JSON.stringify(out).length > MAX) {
    const per = JSON.stringify(out[0] ?? {}).length || 1;
    out = out.slice(0, Math.floor(MAX / per));
  }
}
```
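
`referencedFields` and `pick` are left undefined above. One possible sketch,
assuming a Vega-Lite-style JSON spec and flat rows; the `Row` type and the
column names in the example are hypothetical.

```ts
type Row = Record<string, unknown>; // hypothetical: one flat record

// Collect column names from `field` keys and from datum.X / datum['X'] refs.
function referencedFields(spec: unknown): Set<string> {
  const fields = new Set<string>();
  const visit = (node: unknown): void => {
    if (typeof node === "string") {
      // Group 1: dot access. Group 3: quoted bracket access.
      const re = /\bdatum(?:\.([A-Za-z_$][\w$]*)|\[\s*(['"])(.*?)\2\s*\])/g;
      let m: RegExpExecArray | null;
      while ((m = re.exec(node)) !== null) fields.add(m[1] ?? m[3]);
    } else if (Array.isArray(node)) {
      node.forEach((child) => visit(child));
    } else if (node !== null && typeof node === "object") {
      for (const [key, value] of Object.entries(node)) {
        if (key === "field" && typeof value === "string") fields.add(value);
        visit(value);
      }
    }
  };
  visit(spec);
  return fields;
}

// Copy only the columns named in `keep`.
function pick(row: Row, keep: Set<string>): Row {
  const picked: Row = {};
  for (const key of Object.keys(row)) {
    if (keep.has(key)) picked[key] = row[key];
  }
  return picked;
}

// Hypothetical spec: `density` is an alias, its sources appear only via datum.
const exampleSpec = {
  transform: [{ calculate: "datum.pop / datum['area km2']", as: "density" }],
  encoding: { x: { field: "state" }, y: { field: "density" } },
};
const exampleKeep = referencedFields(exampleSpec);
// contains "pop", "area km2", "state", "density"
```

Collecting an extra name (like the alias `density`) is harmless because `pick`
only copies keys the row has. Missing one is not, so extend the walk if your
specs name columns under other keys or use nested field paths.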

## Heavy assets go via `callServerTool`, not the result

Geometry, image bytes, or any blob the widget needs but Claude doesn't should
be served by a separate tool the widget calls after mount:

```js
const topo = await app.callServerTool({ name: "get-topojson", arguments: { level } });
```

Mark that helper tool with `_meta.ui.visibility: ["app"]` so it doesn't appear
in Claude's tool list.
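
A sketch of where that metadata sits and what it is meant to do. The
`render-map` tool, the `ToolInfo` type, and `visibleTo` are hypothetical, and
the filter only models the filtering a host would apply. The `"model"` value
and the rule that a missing `visibility` means both audiences are assumptions.

```ts
type Audience = "model" | "app"; // assumption: "model" is the counterpart of "app"

// Hypothetical: only the descriptor fields relevant to visibility.
interface ToolInfo {
  name: string;
  description: string;
  _meta?: { ui?: { visibility?: Audience[] } };
}

const tools: ToolInfo[] = [
  { name: "render-map", description: "Hypothetical tool Claude calls" },
  {
    name: "get-topojson",
    description: "Geometry for the widget",
    _meta: { ui: { visibility: ["app"] } }, // widget-only
  },
];

// Names of the tools a given audience can see.
function visibleTo(list: ToolInfo[], audience: Audience): string[] {
  return list
    .filter((t) => {
      const visibility = t._meta?.ui?.visibility;
      // Assumption: no visibility set means visible to both audiences.
      return visibility === undefined || visibility.includes(audience);
    })
    .map((t) => t.name);
}

visibleTo(tools, "model"); // ["render-map"]
visibleTo(tools, "app"); // ["render-map", "get-topojson"]
```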
