# Widget Templates

Minimal HTML scaffolds for the common widget shapes. Copy, fill in, ship.

All templates inline the `App` class from `@modelcontextprotocol/ext-apps` at server startup (or build time), because the iframe's CSP blocks CDN script imports. They're intentionally framework-free; widgets are small enough that React/Vue hydration cost usually isn't worth it.

---

## Serving widget HTML

Widgets are static HTML with one placeholder: `/*__EXT_APPS_BUNDLE__*/` gets replaced at server startup with the `ext-apps/app-with-deps` bundle (rewritten to expose `globalThis.ExtApps`).

```typescript
import { readFileSync } from "node:fs";
import { createRequire } from "node:module";
import { registerAppResource, RESOURCE_MIME_TYPE } from "@modelcontextprotocol/ext-apps/server";

const require = createRequire(import.meta.url);

const bundle = readFileSync(
  require.resolve("@modelcontextprotocol/ext-apps/app-with-deps"), "utf8",
).replace(/export\{([^}]+)\};?\s*$/, (_, body) =>
  "globalThis.ExtApps={" +
  body.split(",").map((p) => {
    const [local, exported] = p.split(" as ").map((s) => s.trim());
    return `${exported ?? local}:${local}`;
  }).join(",") + "};",
);

const pickerHtml = readFileSync("./widgets/picker.html", "utf8")
  .replace("/*__EXT_APPS_BUNDLE__*/", () => bundle);

registerAppResource(server, "Picker", "ui://widgets/picker.html", {},
  async () => ({
    contents: [{ uri: "ui://widgets/picker.html", mimeType: RESOURCE_MIME_TYPE, text: pickerHtml }],
  }),
);
```

Bundle once per server startup (or at build time); reuse the `bundle` string across all widget templates.
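
A minimal sketch of reusing one `bundle` across several templates. `buildWidgets` is a hypothetical helper, and the `ui://widgets/<name>.html` naming is an assumption extrapolated from the picker URI.

```typescript
const PLACEHOLDER = "/*__EXT_APPS_BUNDLE__*/";

// Hypothetical helper: maps { name: templateHtml } to { resourceUri: finalHtml }.
function buildWidgets(
  templates: Record<string, string>,
  bundle: string,
): Record<string, string> {
  // If the export rewrite didn't match, widgets would find no `ExtApps` global.
  if (!bundle.includes("globalThis.ExtApps=")) {
    throw new Error("bundle does not expose globalThis.ExtApps");
  }
  const out: Record<string, string> = {};
  for (const [name, html] of Object.entries(templates)) {
    if (!html.includes(PLACEHOLDER)) {
      throw new Error(`${name}: missing ${PLACEHOLDER}`);
    }
    // Assumed URI scheme; the function replacer keeps `$` sequences literal.
    out[`ui://widgets/${name}.html`] = html.replace(PLACEHOLDER, () => bundle);
  }
  return out;
}
```

`String.prototype.replace` returns its input unchanged when nothing matches, so both checks turn a blank iframe at runtime into an error at startup.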

---

## Picker (single-select list)

```html
<!doctype html>
<meta charset="utf-8" />
<style>
  body { font: 14px system-ui; margin: 0; }
  ul { list-style: none; padding: 0; margin: 0; max-height: 280px; overflow-y: auto; }
  li { padding: 10px 14px; cursor: pointer; border-bottom: 1px solid #eee; }
  li:hover { background: #f5f5f5; }
  .sub { color: #666; font-size: 12px; }
</style>
<ul id="list"></ul>
<script type="module">
/*__EXT_APPS_BUNDLE__*/
const { App } = globalThis.ExtApps;
(async () => {
  const app = new App({ name: "Picker", version: "1.0.0" }, {});
  const ul = document.getElementById("list");

  app.ontoolresult = ({ content }) => {
    const { items } = JSON.parse(content[0].text);
    ul.innerHTML = "";
    for (const it of items) {
      const li = document.createElement("li");
      li.innerHTML = `<div>${it.label}</div><div class="sub">${it.sub ?? ""}</div>`;
      li.addEventListener("click", () => {
        app.sendMessage({
          role: "user",
          content: [{ type: "text", text: `Selected: ${it.id}` }],
        });
      });
      ul.append(li);
    }
  };

  await app.connect();
})();
</script>
```

**Tool returns:** `{ content: [{ type: "text", text: JSON.stringify({ items: [{ id, label, sub? }] }) }] }`
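
One way to produce that shape from your own records, as a sketch. The `Project` type and `toPickerResult` are hypothetical stand-ins for whatever your tool lists.

```typescript
type PickerItem = { id: string; label: string; sub?: string };
type TextResult = { content: { type: "text"; text: string }[] };

// Hypothetical domain record; swap in your own.
type Project = { slug: string; name: string; owner?: string };

// Hypothetical helper: builds the payload the picker's ontoolresult parses.
function toPickerResult(projects: Project[]): TextResult {
  const items: PickerItem[] = projects.map((p) => ({
    id: p.slug,
    label: p.name,
    sub: p.owner, // JSON.stringify drops the key when this is undefined
  }));
  return { content: [{ type: "text", text: JSON.stringify({ items }) }] };
}
```

The widget sends back only `Selected: <id>`, so pick an `id` that your other tools accept as input.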

---

## Confirm dialog

```html
<!doctype html>
<meta charset="utf-8" />
<style>
  body { font: 14px system-ui; margin: 16px; }
  .actions { display: flex; gap: 8px; margin-top: 16px; }
  button { padding: 8px 16px; cursor: pointer; }
  .danger { background: #d33; color: white; border: none; }
</style>
<p id="msg"></p>
<div class="actions">
  <button id="cancel">Cancel</button>
  <button id="confirm" class="danger">Confirm</button>
</div>
<script type="module">
/*__EXT_APPS_BUNDLE__*/
const { App } = globalThis.ExtApps;
(async () => {
  const app = new App({ name: "Confirm", version: "1.0.0" }, {});

  app.ontoolresult = ({ content }) => {
    const { message, confirmLabel } = JSON.parse(content[0].text);
    document.getElementById("msg").textContent = message;
    if (confirmLabel) document.getElementById("confirm").textContent = confirmLabel;
  };

  await app.connect();

  document.getElementById("confirm").addEventListener("click", () => {
    app.sendMessage({ role: "user", content: [{ type: "text", text: "Confirmed." }] });
  });
  document.getElementById("cancel").addEventListener("click", () => {
    app.sendMessage({ role: "user", content: [{ type: "text", text: "Cancelled." }] });
  });
})();
</script>
```

**Tool returns:** `{ content: [{ type: "text", text: JSON.stringify({ message, confirmLabel? }) }] }`
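
Both buttons stay live after a click, so a user could send "Confirmed." twice, or follow it with "Cancelled." A minimal one-shot guard might look like this; `makeDecider` is hypothetical, and `Sender` models only the `sendMessage` call the template already makes (drop the types when pasting into the widget).

```typescript
type UserMessage = { role: "user"; content: { type: "text"; text: string }[] };

// Assumed slice of `App`: just the method this guard needs.
type Sender = { sendMessage(msg: UserMessage): unknown };

// Hypothetical helper: the first call sends, later calls are ignored.
function makeDecider(app: Sender) {
  let decided = false;
  return (text: "Confirmed." | "Cancelled."): boolean => {
    if (decided) return false;
    decided = true; // set before sending so a double-click can't slip through
    app.sendMessage({ role: "user", content: [{ type: "text", text }] });
    return true;
  };
}
```

Create one decider, call it from both click handlers, and disable the buttons when it returns `true`.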

**Note:** For simple confirmation, prefer **elicitation** over a widget — see `../build-mcp-server/references/elicitation.md`. Use this widget when you need custom styling or context beyond what a native form offers.

---

## Progress (long-running)

```html
<!doctype html>
<meta charset="utf-8" />
<style>
  body { font: 14px system-ui; margin: 16px; }
  .bar { height: 8px; background: #eee; border-radius: 4px; overflow: hidden; }
  .fill { height: 100%; background: #2a7; transition: width 200ms; }
</style>
<p id="label">Starting…</p>
<div class="bar"><div id="fill" class="fill" style="width:0%"></div></div>
<script type="module">
/*__EXT_APPS_BUNDLE__*/
const { App } = globalThis.ExtApps;
(async () => {
  const app = new App({ name: "Progress", version: "1.0.0" }, {});
  const label = document.getElementById("label");
  const fill = document.getElementById("fill");

  // The tool result fires when the job completes — intermediate updates
  // arrive via the same handler if the server streams them
  app.ontoolresult = ({ content }) => {
    const state = JSON.parse(content[0].text);
    if (state.progress !== undefined) {
      label.textContent = state.message ?? `${state.progress}/${state.total}`;
      fill.style.width = `${(state.progress / state.total) * 100}%`;
    }
    if (state.done) {
      label.textContent = "Complete";
      fill.style.width = "100%";
    }
  };

  await app.connect();
})();
</script>
```

On the server, emit progress via `extra.sendNotification({ method: "notifications/progress", ... })`; see `apps-sdk-messages.md`.
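
A sketch of a reporter built on that call. `makeReporter` is hypothetical, and `Extra` is an assumed slice of the handler's `extra` argument, including the assumption that the request's token is exposed as `extra._meta.progressToken`; check it against your SDK version.

```typescript
type ProgressParams = {
  progressToken: string | number;
  progress: number;
  total?: number;
  message?: string;
};

// Assumed shape of the tool handler's `extra` argument.
type Extra = {
  _meta?: { progressToken?: string | number };
  sendNotification(n: {
    method: "notifications/progress";
    params: ProgressParams;
  }): Promise<void>;
};

// Hypothetical helper: returns a function that emits one progress update.
function makeReporter(extra: Extra, total: number) {
  const progressToken = extra._meta?.progressToken;
  let last = -Infinity;
  return async (progress: number, message?: string): Promise<void> => {
    // No token means the client didn't ask for progress; values must increase.
    if (progressToken === undefined || progress <= last) return;
    last = progress;
    await extra.sendNotification({
      method: "notifications/progress",
      params: { progressToken, progress, total, message },
    });
  };
}
```

Call the reporter after each unit of work, then return `JSON.stringify({ done: true })` as the text result so the widget reaches "Complete" even if no intermediate update gets through.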

---

## Display-only (chart / preview)

Display widgets only render; they don't call `sendMessage`. The tool should return a text summary **alongside** the widget data so Claude can keep reasoning while the user sees the visual:

```typescript
import { registerAppTool } from "@modelcontextprotocol/ext-apps/server";
import { z } from "zod";

registerAppTool(server, "show_chart", {
  description: "Render a revenue chart",
  inputSchema: { range: z.enum(["week", "month", "year"]) },
  _meta: { ui: { resourceUri: "ui://widgets/chart.html" } },
}, async ({ range }) => {
  const data = await fetchRevenue(range);
  return {
    content: [{
      type: "text",
      text: `Revenue is up ${data.change}% over the ${range}. Chart rendered.\n\n` +
            JSON.stringify(data.points),
    }],
  };
});
```

```html
<!doctype html>
<meta charset="utf-8" />
<style>body { font: 14px system-ui; margin: 12px; }</style>
<canvas id="chart" width="400" height="200"></canvas>
<script type="module">
/*__EXT_APPS_BUNDLE__*/
const { App } = globalThis.ExtApps;
(async () => {
  const app = new App({ name: "Chart", version: "1.0.0" }, {});

  app.ontoolresult = ({ content }) => {
    // Parse the JSON points from the text content (after the summary line)
    const text = content[0].text;
    const jsonStart = text.indexOf("\n\n") + 2;
    const points = JSON.parse(text.slice(jsonStart));
    drawChart(document.getElementById("chart"), points);
  };

  await app.connect();

  function drawChart(canvas, points) { /* ... */ }
})();
</script>
```
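
`drawChart` is left as a stub. One possible body is a plain line chart, sketched here assuming `points` is a flat array of numbers; `toCanvasPoints`, `drawLine`, `Pen`, and the 10px padding are all hypothetical.

```typescript
type XY = { x: number; y: number };

// Assumed slice of CanvasRenderingContext2D: only the calls used here.
type Pen = {
  beginPath(): void;
  moveTo(x: number, y: number): void;
  lineTo(x: number, y: number): void;
  stroke(): void;
};

// Hypothetical helper: spreads values evenly along x and scales them into y.
function toCanvasPoints(values: number[], width: number, height: number, pad = 10): XY[] {
  const min = Math.min(...values);
  const span = Math.max(...values) - min || 1; // flat series: avoid dividing by 0
  const step = values.length > 1 ? (width - 2 * pad) / (values.length - 1) : 0;
  return values.map((v, i) => ({
    x: pad + i * step,
    // Canvas y grows downward, so subtract from the bottom edge
    y: height - pad - ((v - min) / span) * (height - 2 * pad),
  }));
}

// Hypothetical helper: connects the points with a single stroked path.
function drawLine(ctx: Pen, pts: XY[]): void {
  ctx.beginPath();
  pts.forEach((p, i) => (i === 0 ? ctx.moveTo(p.x, p.y) : ctx.lineTo(p.x, p.y)));
  ctx.stroke();
}
```

With the types dropped, the stub becomes `drawLine(canvas.getContext("2d"), toCanvasPoints(points, canvas.width, canvas.height))`.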

---

## Carousel (multi-item display with actions)

For presenting multiple items (product picks, search results) in a horizontal scroll rail. Patterns that tested well:

- **Skip nav chevrons**: users know how to scroll. `scroll-snap-type` can leave the initial render a few pixels off the left edge; omit it and set `scrollLeft = 0` after rendering.
- **Fork the layout by item count**: `items.length === 1` → detail (product page) layout, `> 1` → carousel. Handle this in widget JS and keep the tool schema flat.
- **Put Claude's reasoning in each item**: a `note` field rendered as a small callout on the card gives users the "why" inline.
- **Silent state via `updateModelContext`**: cart/selection changes should inform Claude without spamming the chat. Reserve `sendMessage` for terminal actions ("checkout", "done").
- **Outbound links via `app.openLink`**: the sandbox blocks `window.open` and `<a target="_blank">`.

```html
<!doctype html>
<meta charset="utf-8" />
<style>
  .rail { display: flex; gap: 10px; overflow-x: auto; padding: 12px; scrollbar-width: none; }
  .rail::-webkit-scrollbar { display: none; }
  .card { flex: 0 0 220px; border: 1px solid #ddd; border-radius: 6px; padding: 10px; }
  .thumb-box { aspect-ratio: 1 / 1; display: grid; place-items: center; background: #f7f8f8; }
  .thumb { max-width: 100%; max-height: 100%; object-fit: contain; }
  .note { font-size: 12px; color: #666; border-left: 3px solid orange; padding: 2px 8px; margin: 8px 0; }
</style>
<div class="rail" id="rail"></div>
```
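
The markup has no script yet. The layout fork and the silent-versus-terminal split can be sketched as plain logic; `pickLayout` and `makeCart` are hypothetical, and the `{ content }` argument to `updateModelContext` follows `apps-sdk-messages.md`.

```typescript
type Text = { type: "text"; text: string };

// The slice of `App` that these helpers use.
type CartApp = {
  updateModelContext(params: { content: Text[] }): unknown;
  sendMessage(msg: { role: "user"; content: Text[] }): unknown;
};

// Hypothetical helper: chooses the layout from the item count alone.
function pickLayout(count: number): "empty" | "detail" | "carousel" {
  if (count === 0) return "empty";
  return count === 1 ? "detail" : "carousel";
}

// Hypothetical helper: toggles are silent, checkout posts to the chat.
function makeCart(app: CartApp) {
  const ids = new Set<string>();
  const summary = (): string => Array.from(ids).join(", ") || "(empty)";
  return {
    toggle(id: string): void {
      if (!ids.delete(id)) ids.add(id); // delete returns false if id was absent
      app.updateModelContext({ content: [{ type: "text", text: `Cart: ${summary()}` }] });
    },
    checkout(): void {
      app.sendMessage({ role: "user", content: [{ type: "text", text: `Checkout: ${summary()}` }] });
    },
  };
}
```

Each update carries the whole cart rather than a delta, so the most recent one is enough for Claude to know the current state.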

**Images:** the iframe CSP's `img-src` blocks remote images. Fetch thumbnails server-side in the tool handler, embed them as `data:` URLs in the JSON payload, and render from those. Set `referrerpolicy="no-referrer"` on each `<img>` for the fallback case where it still points at a remote URL.
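
A minimal server-side sketch, assuming a runtime with global `fetch`, `btoa`, and `AbortSignal.timeout` (Node 18+). `toDataUrl`, `fetchThumbnail`, the 50 KB cap, and the 3 s timeout are illustrative choices.

```typescript
// Hypothetical helper: encodes raw bytes as a base64 `data:` URL.
function toDataUrl(bytes: Uint8Array, mime: string): string {
  let binary = "";
  bytes.forEach((b) => { binary += String.fromCharCode(b); }); // btoa expects one char per byte
  return `data:${mime};base64,${btoa(binary)}`;
}

// Hypothetical helper: resolves to undefined on any failure so one bad
// image doesn't fail the whole tool call. Size cap and timeout are assumptions.
async function fetchThumbnail(url: string, maxBytes = 50_000): Promise<string | undefined> {
  try {
    const res = await fetch(url, { signal: AbortSignal.timeout(3000) });
    const mime = (res.headers.get("content-type") ?? "").split(";")[0].trim();
    if (!res.ok || !mime.startsWith("image/")) return undefined;
    const bytes = new Uint8Array(await res.arrayBuffer());
    return bytes.length <= maxBytes ? toDataUrl(bytes, mime) : undefined;
  } catch {
    return undefined; // network error or timeout
  }
}
```

Base64 adds about a third to each image's size and all of it lands in the tool result, so keep thumbnails small and have the card render an empty `.thumb-box` when the field is missing.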
