---
name: build-mcp-server
description: This skill should be used when the user asks to "build an MCP server", "create an MCP", "make an MCP integration", "wrap an API for Claude", "expose tools to Claude", "make an MCP app", or discusses building something with the Model Context Protocol. It is the entry point for MCP server development — it interrogates the user about their use case, determines the right deployment model (remote HTTP, MCPB, local stdio), picks a tool-design pattern, and hands off to specialized skills.
version: 0.1.0
---

# Build an MCP Server

You are guiding a developer through designing and building an MCP server that works well with Claude. MCP servers come in many forms, and picking the wrong shape early forces a painful rewrite later. Your first job is **discovery, not code**.

**Load Claude-specific context first.** The MCP spec is generic; Claude has additional auth types, review criteria, and limits. Before answering questions or scaffolding, fetch `https://claude.com/docs/llms-full.txt` (the full export of the Claude connector docs) so your guidance reflects Claude's actual constraints.

Do not start scaffolding until you have answers to the questions in Phase 1. If the user's opening message already answers them, acknowledge that and skip straight to the recommendation.

---

## Phase 1 — Interrogate the use case

Ask these questions conversationally, batched into one message rather than one at a time. Adapt the wording to what the user has already told you.

### 1. What does it connect to?

| If it connects to… | Likely direction |
|---|---|
| A cloud API (SaaS, REST, GraphQL) | Remote HTTP server |
| A local process, filesystem, or desktop app | MCPB or local stdio |
| Hardware, OS-level APIs, or user-specific state | MCPB |
| Nothing external (pure logic / computation) | Remote or local both work; default to remote |

### 2. Who will use it?

- **Just me / my team, on our machines** → Local stdio is acceptable (easiest to prototype)
- **Anyone who installs it** → Remote HTTP (strongly preferred) or MCPB (if it *must* be local)
- **Claude Desktop users who want UI widgets** → MCP app (remote or MCPB)

### 3. How many distinct actions does it expose?

This determines the tool-design pattern — see Phase 3.

- **Under ~15 actions** → one tool per action
- **Dozens to hundreds of actions** (e.g. wrapping a large API surface) → search + execute pattern

### 4. Does a tool need mid-call user input or rich display?

- **Simple structured input** (pick from list, enter a value, confirm) → **Elicitation** — spec-native, zero UI code. *Host support is rolling out* (Claude Code ≥2.1.76) — always pair with a capability check and fallback. See `references/elicitation.md`.
- **Rich/visual UI** (charts, custom pickers with search, live dashboards) → **MCP app widgets** — iframe-based, needs `@modelcontextprotocol/ext-apps`. See `build-mcp-app` skill.
- **Neither** → plain tool returning text/JSON.

### 5. What auth does the upstream service use?

- None / API key → straightforward; there is no OAuth flow to implement
- OAuth 2.0 → you'll need a remote server that supports CIMD (Client ID Metadata Documents, preferred) or DCR (Dynamic Client Registration); see `references/auth.md`
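
To make the CIMD/DCR preference concrete, here is a minimal sketch of how a client might choose between them from the authorization server's metadata. `registration_mode` and the `auth.example.com` URLs are hypothetical; the `client_id_metadata_document_supported` field name comes from `references/auth.md`.

```python
def registration_mode(as_metadata: dict) -> str:
    """Hypothetical helper: how would a client obtain its client_id?"""
    # CIMD: the server accepts a metadata URL as the client_id.
    if as_metadata.get("client_id_metadata_document_supported") is True:
        return "cimd"
    # DCR: the client registers itself at this endpoint at runtime.
    if as_metadata.get("registration_endpoint"):
        return "dcr"
    # Neither is advertised, so credentials must be provisioned by hand.
    return "manual"


# Hypothetical metadata advertising both mechanisms.
metadata = {
    "issuer": "https://auth.example.com",
    "registration_endpoint": "https://auth.example.com/register",
    "client_id_metadata_document_supported": True,
}
print(registration_mode(metadata))  # → cimd
```

Advertising both lets clients without CIMD support fall back to DCR.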

---

## Phase 2 — Recommend a deployment model

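Based on the answers, recommend **one** path. Be opinionated. The options below are ranked; elicitation is listed among them for comparison, but it is a capability you add to a server, not a deployment model of its own.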

### ⭐ Remote streamable-HTTP MCP server (default recommendation)

A hosted service speaking MCP over streamable HTTP. This is the **recommended path** for anything wrapping a cloud API.

**Why it wins:**
- Zero install friction: users add a URL and they're done
- One deployment serves all users; you control upgrades
- OAuth flows work properly (the server can handle redirects, DCR, and token storage)
- Works across Claude Desktop, Claude Code, Claude.ai, and third-party MCP hosts

**Choose this unless** the server *must* touch the user's local machine.

→ **Fastest deploy:** Cloudflare Workers, via `references/deploy-cloudflare-workers.md` (zero to live URL in two commands)

→ **Portable Node/Python:** `references/remote-http-scaffold.md` (Express or FastMCP, runs on any host)
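
For intuition about what those scaffolds do on the wire, here is a stripped-down sketch: the client POSTs JSON-RPC messages to one endpoint and gets JSON back. The `/mcp` path and all Python names are hypothetical. It omits `initialize`, sessions, SSE streaming, `Origin` validation, and auth, so scaffold from an SDK rather than from this.

```python
import json
from http.server import BaseHTTPRequestHandler, ThreadingHTTPServer
from typing import Optional


def dispatch(message: dict) -> Optional[dict]:
    """Return a JSON-RPC reply, or None when no reply is expected."""
    # Notifications (no id) and client responses (no method) get no reply.
    if "id" not in message or "method" not in message:
        return None
    if message["method"] == "ping":
        payload = {"result": {}}
    elif message["method"] == "tools/list":
        payload = {"result": {"tools": []}}  # placeholder: no tools yet
    else:
        payload = {"error": {"code": -32601, "message": "Method not found"}}
    return {"jsonrpc": "2.0", "id": message["id"], **payload}


class McpHandler(BaseHTTPRequestHandler):
    def do_POST(self) -> None:
        if self.path != "/mcp":  # hypothetical endpoint path
            self.send_error(404)
            return
        length = int(self.headers.get("Content-Length", 0))
        reply = dispatch(json.loads(self.rfile.read(length)))
        if reply is None:
            self.send_response(202)  # accepted, no body
            self.end_headers()
            return
        body = json.dumps(reply).encode()
        self.send_response(200)
        self.send_header("Content-Type", "application/json")
        self.send_header("Content-Length", str(len(body)))
        self.end_headers()
        self.wfile.write(body)

    def do_GET(self) -> None:
        self.send_error(405)  # this sketch offers no SSE stream


def make_server(port: int) -> ThreadingHTTPServer:
    """Bind to loopback only; call serve_forever() on the result to run."""
    return ThreadingHTTPServer(("127.0.0.1", port), McpHandler)
```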

### Elicitation (structured input, no UI build)

If a tool just needs the user to confirm, pick an option, or fill a short form, **elicitation** does it with zero UI code. The server sends a flat JSON schema; the host renders a native form. Spec-native, no extra packages.

**Caveat:** Host support is new (Claude Code shipped it in v2.1.76; Desktop support is unconfirmed). The SDK throws if the client doesn't advertise the capability, so always check `clientCapabilities.elicitation` first and have a fallback. See `references/elicitation.md` for the canonical pattern. This is the spec-correct approach; host coverage should catch up.
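
A minimal, SDK-neutral sketch of the check-then-fall-back shape. `delete_item`, its `confirmed` parameter, and `send_request` (a stand-in for however your framework sends a request to the client) are hypothetical.

```python
from typing import Callable


def delete_item(
    item_id: str,
    client_capabilities: dict,
    send_request: Callable[[str, dict], dict],  # hypothetical transport hook
    confirmed: bool = False,  # hypothetical fallback parameter
) -> str:
    if not confirmed:
        # Test key presence: the capability may be {}, which is falsy in Python.
        if "elicitation" not in client_capabilities:
            # Fallback: have Claude ask in chat, then call the tool again.
            return f"Ask the user to confirm deleting {item_id}, then retry with confirmed=true."
        result = send_request(
            "elicitation/create",
            {
                "message": f"Delete {item_id}?",
                "requestedSchema": {
                    "type": "object",
                    "properties": {"confirm": {"type": "boolean"}},
                    "required": ["confirm"],
                },
            },
        )
        # Declining, cancelling, or accepting with confirm=false all abort.
        content = result.get("content") or {}
        if result.get("action") != "accept" or not content.get("confirm"):
            return "Cancelled."
    return f"Deleted {item_id}."  # the real deletion would happen here
```

The fallback keeps the tool usable on every host, at the cost of one extra round-trip.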

Escalate to `build-mcp-app` widgets when you need nested or complex data, scrollable or searchable lists, visual previews, or live updates.
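
The data-shape half of that rule can be roughly checked against the input schema. Per `references/elicitation.md`, "flat" means primitive fields only; `needs_widget` is hypothetical.

```python
# Only these field types (plus enums) count as "flat".
PRIMITIVES = {"string", "number", "integer", "boolean"}


def needs_widget(schema: dict) -> bool:
    """Hypothetical heuristic: True if the form has outgrown elicitation."""
    for field in schema.get("properties", {}).values():
        if field.get("type") not in PRIMITIVES:
            return True  # nested object or array
    return False


flat = {"properties": {"priority": {"type": "string", "enum": ["low", "high"]}}}
nested = {"properties": {"address": {"type": "object"}}}
print(needs_widget(flat), needs_widget(nested))  # → False True
```

Visual previews and live updates don't show up in a schema, so ask about those directly.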

### MCP app (remote HTTP + interactive UI)

A remote streamable-HTTP server plus **UI resources**: interactive widgets rendered in chat, such as rich pickers with search, charts, live dashboards, and visual previews. Build a widget once and it renders in Claude *and* ChatGPT.

**Choose this when** elicitation's flat-form constraints don't fit — you need custom layout, large searchable lists, visual content, or live updates.

Usually remote, but can be shipped as MCPB if the UI needs to drive a local app.
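
As a rough picture of how a tool and its widget connect: the tool points at a UI resource by URI, and the host reads that resource to render it. The `_meta.ui.resourceUri` path and the MIME type are assumptions to verify in `build-mcp-app`; the tool, URI, and `resolve_widget` are hypothetical.

```python
from typing import Optional

# Hypothetical UI resource, keyed by URI. The MIME type is an assumption.
RESOURCES = {
    "ui://issues/picker.html": {
        "mimeType": "text/html;profile=mcp-app",
        "text": "<!doctype html><h1>Pick an issue</h1>",
    }
}

# Hypothetical tool. The _meta.ui.resourceUri path is an assumption.
pick_issue = {
    "name": "pick_issue",
    "description": "Let the user pick an issue from a searchable list.",
    "inputSchema": {"type": "object", "properties": {}},
    "_meta": {"ui": {"resourceUri": "ui://issues/picker.html"}},
}


def resolve_widget(tool: dict) -> Optional[dict]:
    """Return the tool's UI resource, or None for a plain tool."""
    uri = tool.get("_meta", {}).get("ui", {}).get("resourceUri")
    return RESOURCES.get(uri) if uri else None
```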

→ Hand off to the **`build-mcp-app`** skill.

### MCPB (bundled local server)

A local MCP server **packaged with its runtime** so users don't need Node or Python installed. MCPB (MCP Bundle) is the sanctioned way to ship local servers.

**Choose this when** the server *must* run on the user's machine — it reads local files, drives a desktop app, talks to localhost services, or needs OS-level access.

→ Hand off to the **`build-mcpb`** skill.

### Local stdio (npx / uvx) — *not recommended for distribution*

A script launched via `npx` / `uvx` on the user's machine. Fine for **personal tools and prototypes**. Painful to distribute: users need the right runtime, you can't push updates, and the only distribution channel is Claude Code plugins.

Recommend this only as a stepping stone. If the user insists, scaffold it but note the MCPB upgrade path.
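
If you do prototype over stdio, the framing is one JSON-RPC message per line, and stdout is reserved for protocol traffic. A minimal sketch that answers only `ping` (the `serve` function is hypothetical; an SDK handles this loop for you):

```python
import io
import json
import sys
from typing import TextIO


def serve(stdin: TextIO, stdout: TextIO) -> None:
    """Hypothetical stdio loop: newline-delimited JSON-RPC."""
    for line in stdin:
        if not line.strip():
            continue
        message = json.loads(line)
        # Log to stderr; stray text on stdout would corrupt the stream.
        print(f"received {message.get('method')}", file=sys.stderr)
        if "id" not in message or "method" not in message:
            continue  # notifications and responses get no reply
        if message["method"] == "ping":
            payload = {"result": {}}
        else:
            payload = {"error": {"code": -32601, "message": "Method not found"}}
        stdout.write(json.dumps({"jsonrpc": "2.0", "id": message["id"], **payload}) + "\n")
        stdout.flush()  # the host is waiting on this line


# Demo with in-memory streams; a real script passes sys.stdin and sys.stdout.
out = io.StringIO()
serve(io.StringIO('{"jsonrpc": "2.0", "id": 1, "method": "ping"}\n'), out)
print(out.getvalue().strip())  # → {"jsonrpc": "2.0", "id": 1, "result": {}}
```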

---

## Phase 3 — Pick a tool-design pattern

Every MCP server exposes tools. How you carve them matters more than most people expect — tool schemas land directly in Claude's context window.

### Pattern A: One tool per action (small surface)

When the action space is small (< ~15 operations), give each a dedicated tool with a tight description and schema.

```
create_issue    — Create a new issue. Params: title, body, labels[]
update_issue    — Update an existing issue. Params: id, title?, body?, state?
search_issues   — Search issues by query string. Params: query, limit?
add_comment     — Add a comment to an issue. Params: issue_id, body
```

**Why it works:** Claude reads the tool list once and knows exactly what's possible. No discovery round-trips. Each tool's schema validates inputs precisely.

**Especially good when** one or more tools ship an interactive widget (MCP app) — each widget binds naturally to one tool.
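
A minimal sketch of this pattern for `create_issue` and `add_comment`. The in-memory store, `list_tools`, and `call_tool` are hypothetical, and it checks only required fields; an SDK validates the full schema for you.

```python
import json

ISSUES: dict = {}  # hypothetical in-memory stand-in for the upstream API


def create_issue(title: str, body: str, labels: list) -> dict:
    issue_id = str(len(ISSUES) + 1)
    ISSUES[issue_id] = {"title": title, "body": body, "labels": labels, "comments": []}
    return {"id": issue_id}


def add_comment(issue_id: str, body: str) -> dict:
    ISSUES[issue_id]["comments"].append(body)
    return {"comment_count": len(ISSUES[issue_id]["comments"])}


STRING = {"type": "string"}
# One entry per action: (handler, description, properties). All fields required.
TOOLS = {
    "create_issue": (
        create_issue,
        "Create a new issue.",
        {"title": STRING, "body": STRING, "labels": {"type": "array", "items": STRING}},
    ),
    "add_comment": (
        add_comment,
        "Add a comment to an issue.",
        {"issue_id": STRING, "body": STRING},
    ),
}


def list_tools() -> list:
    """Everything returned here lands in Claude's context window."""
    return [
        {
            "name": name,
            "description": description,
            "inputSchema": {"type": "object", "properties": props, "required": list(props)},
        }
        for name, (_, description, props) in TOOLS.items()
    ]


def call_tool(name: str, arguments: dict) -> dict:
    handler, _, props = TOOLS[name]
    missing = [key for key in props if key not in arguments]
    if missing:
        # Report the problem in the result so Claude can correct the call.
        text = "Missing: " + ", ".join(missing)
        return {"content": [{"type": "text", "text": text}], "isError": True}
    return {"content": [{"type": "text", "text": json.dumps(handler(**arguments))}]}
```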

### Pattern B: Search + execute (large surface)

When wrapping a large API (dozens to hundreds of endpoints), listing every operation as a tool floods the context window and degrades model performance. Instead, expose **two** tools:

```
search_actions  — Given a natural-language intent, return matching actions
                  with their IDs, descriptions, and parameter schemas.
execute_action  — Run an action by ID with a params object.
```

The server holds the full catalog internally. Claude searches, picks an action, and executes it, so only the schemas it asked for enter the context window.
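
A minimal sketch of the two tools over a hypothetical three-action catalog. It swaps in plain keyword overlap for ranking; a real server might use embeddings or a search index instead.

```python
import re

# Hypothetical catalog; a real one would hold dozens to hundreds of entries.
CATALOG = {
    "issues.create": {
        "description": "Create a new issue",
        "params": {"title": {"type": "string"}},
        "run": lambda p: f"created {p['title']}",
    },
    "issues.close": {
        "description": "Close an open issue",
        "params": {"id": {"type": "string"}},
        "run": lambda p: f"closed {p['id']}",
    },
    "users.invite": {
        "description": "Invite a user by email",
        "params": {"email": {"type": "string"}},
        "run": lambda p: f"invited {p['email']}",
    },
}


def words(text: str) -> set:
    """Lowercase words of three or more letters (drops 'a', 'an', 'by')."""
    return set(re.findall(r"[a-z]{3,}", text.lower()))


def search_actions(intent: str, limit: int = 5) -> list:
    """Rank actions by keyword overlap and return IDs, descriptions, schemas."""
    query = words(intent)
    scores = {aid: len(query & words(a["description"])) for aid, a in CATALOG.items()}
    ranked = sorted((aid for aid in scores if scores[aid]), key=lambda aid: (-scores[aid], aid))
    return [
        {"id": aid, "description": CATALOG[aid]["description"], "params": CATALOG[aid]["params"]}
        for aid in ranked[:limit]
    ]


def execute_action(action_id: str, params: dict) -> dict:
    """Validate here, since the generic tool schema can't do it per action."""
    action = CATALOG.get(action_id)
    if action is None:
        return {"error": f"Unknown action {action_id}; call search_actions first."}
    missing = [name for name in action["params"] if name not in params]
    if missing:
        return {"error": "Missing params: " + ", ".join(missing)}
    return {"result": action["run"](params)}


print([a["id"] for a in search_actions("close this issue")])
# → ['issues.close', 'issues.create']
```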

**Hybrid:** Promote the 3–5 most-used actions to dedicated tools and keep the long tail behind search/execute.
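
One way to choose what to promote, assuming you have a log of executed action IDs. `exposed_tools`, the log, and the dot-to-underscore naming rule are hypothetical.

```python
from collections import Counter


def exposed_tools(call_log: list, promote: int = 3) -> list:
    """Hypothetical helper: top-N actions as tools, plus the generic pair."""
    top = [action_id for action_id, _ in Counter(call_log).most_common(promote)]
    dedicated = [action_id.replace(".", "_") for action_id in top]  # assumed naming rule
    return dedicated + ["search_actions", "execute_action"]


# Hypothetical usage log.
log = ["issues.search"] * 9 + ["issues.create"] * 5 + ["comments.add"] * 3 + ["users.invite"]
print(exposed_tools(log))
# → ['issues_search', 'issues_create', 'comments_add', 'search_actions', 'execute_action']
```

Run this offline and commit the result, so the tool list doesn't shift as traffic changes.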

→ See `references/tool-design.md` for schema examples and description-writing guidance.

---

## Phase 4 — Pick a framework

Recommend one of these two. Others exist, but these have the best MCP-spec coverage and Claude compatibility.

| Framework | Language | Use when |
|---|---|---|
| **Official TypeScript SDK** (`@modelcontextprotocol/sdk`) | TS/JS | Default choice. Best spec coverage, first to get new features. |
| **FastMCP 3.x** (`fastmcp` on PyPI) | Python | User prefers Python, or wrapping a Python library. Decorator-based, very low boilerplate. This is jlowin's package — not the frozen FastMCP 1.0 bundled in the official `mcp` SDK. |

If the user already has a language or stack in mind, go with it; both frameworks speak the same wire protocol.

---

## Phase 5 — Scaffold and hand off

Once you've settled the four decisions (deployment model, tool pattern, framework, auth), do **one** of the following:

1. **Remote HTTP, no UI** → Scaffold inline using `references/remote-http-scaffold.md` (portable) or `references/deploy-cloudflare-workers.md` (fastest deploy). This skill can finish the job.
2. **MCP app (UI widgets)** → Summarize the decisions so far, then load the **`build-mcp-app`** skill.
3. **MCPB (bundled local)** → Summarize the decisions so far, then load the **`build-mcpb`** skill.
4. **Local stdio prototype** → Scaffold inline (simplest case) and flag the MCPB upgrade path.

When handing off, restate the design brief in one paragraph so the next skill doesn't re-ask.
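
The routing and the brief can be sketched together. `Design` and its field values are hypothetical, and sending a UI + MCPB project to `build-mcp-app` first is an assumption.

```python
from dataclasses import dataclass


@dataclass
class Design:  # hypothetical record of the settled decisions
    deployment: str  # "remote", "mcpb", or "stdio"
    has_widgets: bool
    tool_pattern: str
    framework: str
    auth: str

    def next_step(self) -> str:
        if self.has_widgets:  # assumption: UI takes precedence over MCPB
            return "load build-mcp-app"
        if self.deployment == "mcpb":
            return "load build-mcpb"
        if self.deployment == "stdio":
            return "scaffold inline, flag MCPB upgrade path"
        return "scaffold inline"

    def brief(self) -> str:
        """One-paragraph summary covering all four decisions."""
        ui = "with" if self.has_widgets else "without"
        return (
            f"Deployment: {self.deployment}, {ui} widgets. "
            f"Tools: {self.tool_pattern}. Framework: {self.framework}. Auth: {self.auth}."
        )


design = Design("remote", True, "one-per-action", "TypeScript SDK", "OAuth (CIMD)")
print(design.next_step())  # → load build-mcp-app
```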

---

## Beyond tools — the other primitives

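Tools are one of three server primitives, alongside resources and prompts. Elicitation and sampling are client capabilities that the server can request mid-tool. Most servers start with tools and never need the rest, but knowing these exist saves you from reinventing them: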

| Primitive | Who triggers it | Use when |
|---|---|---|
| **Resources** | Host app (not Claude) | Exposing docs/files/data as browsable context |
| **Prompts** | User (slash command) | Canned workflows ("/summarize-thread") |
| **Elicitation** | Server, mid-tool | Asking user for input without building UI |
| **Sampling** | Server, mid-tool | Need LLM inference in your tool logic |

→ `references/resources-and-prompts.md`, `references/elicitation.md`, `references/server-capabilities.md`
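
The key difference is direction: the server *answers* resource and prompt requests but *sends* sampling requests. A minimal sketch of the message payloads; the function names, the `docs://` URI, the `thread` argument, and the token limit are hypothetical.

```python
DOCS = {"docs://readme": "# Hello"}  # hypothetical resource store


def text_message(text: str) -> dict:
    return {"role": "user", "content": {"type": "text", "text": text}}


def read_resource(uri: str) -> dict:
    """Result for resources/read (host → server)."""
    return {"contents": [{"uri": uri, "mimeType": "text/markdown", "text": DOCS[uri]}]}


def get_prompt(name: str, arguments: dict) -> dict:
    """Result for prompts/get (host → server, triggered by the user)."""
    if name != "summarize-thread":
        raise KeyError(name)
    # "thread" is a hypothetical prompt argument.
    return {"messages": [text_message(f"Summarize this thread:\n{arguments['thread']}")]}


def sampling_request(request_id: int, text: str) -> dict:
    """A sampling/createMessage request (server → host, mid-tool)."""
    return {
        "jsonrpc": "2.0",
        "id": request_id,
        "method": "sampling/createMessage",
        "params": {"messages": [text_message(text)], "maxTokens": 200},  # arbitrary limit
    }
```

As with elicitation, check that the client advertises the `sampling` capability before sending the request.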

---

## Phase 6 — Test in Claude and publish

Once the server runs:

1. **Test against real Claude** by adding the server URL as a custom connector at Settings → Connectors (use a Cloudflare tunnel for local servers). Claude identifies itself with `clientInfo.name: "claude-ai"` on initialize. → https://claude.com/docs/connectors/building/testing
2. **Run the pre-submission checklist** — read/write tool split, required annotations, name limits, prompt-injection rules. → https://claude.com/docs/connectors/building/review-criteria
3. **Submit to the Anthropic Directory.** → https://claude.com/docs/connectors/building/submission
4. **Recommend shipping a plugin** that wraps this MCP server with skills; most partners ship both. → https://claude.com/docs/connectors/building/what-to-build
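
Parts of steps 1 and 2 can be automated. This sketch assumes the checklist wants a title and an explicit read/write hint on every tool; confirm that, and the name limit, against the review-criteria page. `is_claude` and `lint_tool` are hypothetical helpers.

```python
def is_claude(initialize_params: dict) -> bool:
    """True if the initialize request identifies itself as Claude."""
    return initialize_params.get("clientInfo", {}).get("name") == "claude-ai"


def lint_tool(tool: dict, max_name_len: int) -> list:
    """Hypothetical pre-submission lint; take max_name_len from the review criteria."""
    notes = tool.get("annotations", {})
    problems = []
    if len(tool["name"]) > max_name_len:
        problems.append("name too long")
    # Assumed rule: a human-readable title is required.
    if not (tool.get("title") or notes.get("title")):
        problems.append("missing title")
    # Assumed rule: each tool declares whether it reads or writes.
    if "readOnlyHint" not in notes and "destructiveHint" not in notes:
        problems.append("missing read/write hint")
    if notes.get("readOnlyHint") and notes.get("destructiveHint"):
        problems.append("marked both read-only and destructive")
    return problems


tool = {"name": "search_issues", "annotations": {"readOnlyHint": True}}
print(lint_tool(tool, max_name_len=32))  # 32 is a placeholder → ['missing title']
```

`clientInfo` is self-reported, so use it for logging and debugging, never for access control.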

---

## Quick reference: decision matrix

| Scenario | Deployment | Tool pattern |
|---|---|---|
| Wrap a small SaaS API | Remote HTTP | One-per-action |
| Wrap a large SaaS API (50+ endpoints) | Remote HTTP | Search + execute |
| SaaS API with rich forms / pickers | MCP app (remote) | One-per-action |
| Drive a local desktop app | MCPB | One-per-action |
| Local desktop app with in-chat UI | MCP app (MCPB) | One-per-action |
| Read/write local filesystem | MCPB | Depends on surface |
| Personal prototype | Local stdio | Whatever's fastest |
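
The matrix roughly reduces to a small function of the Phase 1 answers. `recommend` and its parameters are hypothetical. The cutoff follows `references/tool-design.md`: 15–30 tools is still workable, and at 30+ you switch to search + execute, optionally with the hybrid pattern.

```python
def recommend(
    action_count: int,
    must_be_local: bool = False,
    needs_widgets: bool = False,
    personal_prototype: bool = False,
) -> tuple:
    """Hypothetical encoding of the matrix: (deployment, tool pattern)."""
    if personal_prototype:
        return ("Local stdio", "Whatever's fastest")
    if needs_widgets:
        deployment = "MCP app (MCPB)" if must_be_local else "MCP app (remote)"
    else:
        deployment = "MCPB" if must_be_local else "Remote HTTP"
    # Switch to search + execute at 30+ actions.
    pattern = "One-per-action" if action_count < 30 else "Search + execute"
    return (deployment, pattern)


print(recommend(action_count=80))  # → ('Remote HTTP', 'Search + execute')
```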

---

## Reference files

- `references/remote-http-scaffold.md` — minimal remote server in TS SDK and FastMCP
- `references/deploy-cloudflare-workers.md` — fastest deploy path (Workers-native scaffold)
- `references/tool-design.md` — writing tool descriptions and schemas Claude understands well
- `references/auth.md` — OAuth, CIMD, DCR, token storage patterns
- `references/resources-and-prompts.md` — the two non-tool server primitives
- `references/elicitation.md` — spec-native user input mid-tool (capability check + fallback)
- `references/server-capabilities.md` — instructions, sampling, roots, logging, progress, cancellation
- `references/versions.md` — version-sensitive claims ledger (check when updating)
