# Auth for MCP Servers

Auth is the reason most people end up needing a **remote** server even when a local one would be simpler. OAuth redirects, token storage, and refresh all work cleanly when there's a real hosted endpoint to redirect back to.

## Claude-specific authentication

Claude's MCP client supports only the auth types listed below, so some spec-compliant flows will not work. Full reference: https://claude.com/docs/connectors/building/authentication

| Type | Notes |
|---|---|
| `oauth_dcr` | Dynamic Client Registration (DCR). Supported. For high-volume directory entries, prefer CIMD or Anthropic-held creds, because DCR registers a new client on every fresh connection. |
| `oauth_cimd` | Client ID Metadata Document (CIMD). Supported, recommended over DCR for directory entries. |
| `oauth_anthropic_creds` | Partner provides `client_id`/`client_secret` to Anthropic; user-consent-gated. Contact `mcp-review@anthropic.com`. |
| `custom_connection` | User supplies URL/creds at connect time (Snowflake-style). Contact `mcp-review@anthropic.com`. |
| `none` | Authless. |

**Not supported:** user-pasted bearer tokens (`static_bearer`); pure machine-to-machine `client_credentials` grant without user consent.

**Callback URL** (single, all surfaces): `https://claude.ai/api/mcp/auth_callback`
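
If your authorization server keeps its own redirect allowlist, a minimal sketch of the check might look like this. The URL is the callback above; `ALLOWED_REDIRECTS` and `isAllowedRedirect` are hypothetical names.

```typescript
// Hypothetical allowlist: add one entry per host you intend to support.
const ALLOWED_REDIRECTS = new Set<string>([
  "https://claude.ai/api/mcp/auth_callback",
]);

// Exact string match only. Prefix or substring matching would also accept
// lookalike URLs that merely start with the real callback.
function isAllowedRedirect(redirectUri: string): boolean {
  return ALLOWED_REDIRECTS.has(redirectUri);
}
```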

---

## The three tiers

### Tier 1: No auth / static API key

Server reads a key from env. User provides it once at setup. Done.

```typescript
// Fail fast at startup instead of on the first tool call.
const apiKey = process.env.UPSTREAM_API_KEY;
if (!apiKey) throw new Error("UPSTREAM_API_KEY not set");
```

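Works for local stdio, MCPB, and remote servers alike. The key authenticates your server to the upstream API, not the user to your server, so on a remote server every caller shares it. If this is all you need, stop here.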

### Tier 2: OAuth 2.0 via CIMD (preferred per spec 2025-11-25)

**Client ID Metadata Document.** The MCP host publishes its client metadata at an HTTPS URL and uses that URL *as* its `client_id`. Your authorization server fetches the document, validates it, and proceeds with the auth-code flow. No registration endpoint, no stored client records.
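
A minimal sketch of the fetch-and-validate step, assuming Node 18+ for the global `fetch`. The function names and the 5 second timeout are hypothetical; check the spec for the full list of required validations.

```typescript
interface ClientMetadata {
  client_id: string;
  client_name: string;
  redirect_uris: string[];
}

// Hypothetical helper: the client_id must be an HTTPS URL with a path.
function parseClientIdUrl(clientId: string): URL {
  const url = new URL(clientId);
  if (url.protocol !== "https:") throw new Error("client_id must use https");
  if (url.pathname === "/") throw new Error("client_id must include a path");
  return url;
}

// Hypothetical helper: check the fetched document against the authorize request.
function validateClientMetadata(
  clientId: string,
  redirectUri: string,
  doc: unknown,
): ClientMetadata {
  if (typeof doc !== "object" || doc === null) throw new Error("metadata is not an object");
  const meta = doc as Partial<ClientMetadata>;
  // The document must name the exact URL it was fetched from.
  if (meta.client_id !== clientId) throw new Error("client_id mismatch");
  if (typeof meta.client_name !== "string") throw new Error("missing client_name");
  // The requested redirect must be one the client published.
  if (!Array.isArray(meta.redirect_uris) || !meta.redirect_uris.includes(redirectUri)) {
    throw new Error("redirect_uri not registered");
  }
  return meta as ClientMetadata;
}

async function resolveClient(clientId: string, redirectUri: string): Promise<ClientMetadata> {
  const res = await fetch(parseClientIdUrl(clientId), {
    redirect: "error", // refuse to follow redirects
    signal: AbortSignal.timeout(5000), // assumed timeout
  });
  if (!res.ok) throw new Error(`metadata fetch failed: ${res.status}`);
  return validateClientMetadata(clientId, redirectUri, await res.json());
}
```

The caller controls the `client_id` URL, so the fetch is an SSRF vector. This sketch omits private-IP blocking, response size limits, and caching, all of which a production server would want.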

Spec 2025-11-25 promoted CIMD to SHOULD (preferred). Advertise support via `client_id_metadata_document_supported: true` in your OAuth AS metadata.
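
A sketch of an AS metadata document carrying that flag, assuming public clients that use PKCE. The `/authorize` and `/token` paths and the `authServerMetadata` name are hypothetical.

```typescript
// Hypothetical builder for the JSON body of the AS metadata document.
// `issuer` is assumed to have no trailing slash.
function authServerMetadata(issuer: string) {
  return {
    issuer,
    authorization_endpoint: `${issuer}/authorize`, // assumed path
    token_endpoint: `${issuer}/token`, // assumed path
    response_types_supported: ["code"],
    grant_types_supported: ["authorization_code", "refresh_token"],
    code_challenge_methods_supported: ["S256"], // PKCE
    token_endpoint_auth_methods_supported: ["none"], // assumed: public clients only
    client_id_metadata_document_supported: true, // advertises CIMD
  };
}
```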

**Server responsibilities:**

1. Serve OAuth Authorization Server Metadata (RFC 8414) at `/.well-known/oauth-authorization-server` with `client_id_metadata_document_supported: true`
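2. Serve OAuth Protected Resource Metadata (RFC 9728) under `/.well-known/oauth-protected-resource`, with `authorization_servers` pointing at the issuer from (1)
3. At authorize time: fetch `client_id` as an HTTPS URL, check that the document's `client_id` matches that URL and that the requested `redirect_uri` is listed in it, then proceed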
4. Validate bearer tokens on incoming `/mcp` requests

```
┌─────────┐  client_id=https://...  ┌──────────────┐   upstream OAuth   ┌──────────┐
│ MCP host│ ──────────────────────> │ Your MCP srv │ ─────────────────> │ Upstream │
└─────────┘ <─── bearer token ───── └──────────────┘ <── access token ──└──────────┘
```
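
Step 2 and the entry point of step 4 can be sketched as below: the resource metadata document, plus the `401` challenge that tells an unauthenticated host where to find it. The `example.com` URLs and helper names are hypothetical, and token verification itself is left out.

```typescript
const RESOURCE = "https://mcp.example.com/mcp"; // hypothetical MCP endpoint
const ISSUER = "https://mcp.example.com"; // hypothetical AS issuer

// The well-known segment goes between the origin and the resource path.
function resourceMetadataUrl(resource: string): string {
  const url = new URL(resource);
  const path = url.pathname === "/" ? "" : url.pathname;
  return `${url.origin}/.well-known/oauth-protected-resource${path}`;
}

// JSON body served at resourceMetadataUrl(RESOURCE).
const resourceMetadata = {
  resource: RESOURCE,
  authorization_servers: [ISSUER],
  bearer_methods_supported: ["header"],
};

// Returns the token from an Authorization header, or null if absent or malformed.
function extractBearer(header: string | undefined): string | null {
  const match = /^Bearer (\S+)$/i.exec(header ?? "");
  return match ? match[1] : null;
}

// Response to send when the token is missing.
function unauthorized() {
  return {
    status: 401,
    headers: {
      "WWW-Authenticate": `Bearer resource_metadata="${resourceMetadataUrl(RESOURCE)}"`,
    },
  };
}
```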

### Tier 3: OAuth 2.0 via Dynamic Client Registration (DCR)

**Backward-compat fallback.** Spec 2025-11-25 demoted DCR to MAY. The host discovers your `registration_endpoint`, POSTs its metadata to register itself as a client, receives a `client_id`, then runs the auth-code flow.

Implement DCR if you need to support hosts that haven't moved to CIMD yet. Same server responsibilities as CIMD, but instead of fetching the `client_id` URL you run a registration endpoint that stores client records.
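
A minimal sketch of the registration handler's core, following the RFC 7591 response shape and assuming public clients (no `client_secret`). The in-memory `Map` and the function names are hypothetical stand-ins for your database and router.

```typescript
import { randomUUID } from "node:crypto";

type ClientRecord = {
  client_id: string;
  client_id_issued_at: number;
  redirect_uris: string[];
  token_endpoint_auth_method: "none";
};

const clients = new Map<string, ClientRecord>(); // hypothetical store

// Accept HTTPS redirects, or plain HTTP on a loopback host.
function isAcceptableRedirect(value: unknown): boolean {
  if (typeof value !== "string") return false;
  try {
    const url = new URL(value);
    const loopback = url.hostname === "localhost" || url.hostname === "127.0.0.1";
    return url.protocol === "https:" || (url.protocol === "http:" && loopback);
  } catch {
    return false; // not a parseable URL
  }
}

// Hypothetical handler for POSTs to the registration_endpoint.
function registerClient(body: { redirect_uris?: unknown }): {
  status: number;
  json: Record<string, unknown>;
} {
  const uris = body.redirect_uris;
  if (!Array.isArray(uris) || uris.length === 0 || !uris.every(isAcceptableRedirect)) {
    return { status: 400, json: { error: "invalid_redirect_uri" } };
  }
  const record: ClientRecord = {
    client_id: randomUUID(),
    client_id_issued_at: Math.floor(Date.now() / 1000),
    redirect_uris: uris as string[],
    token_endpoint_auth_method: "none",
  };
  clients.set(record.client_id, record);
  return { status: 201, json: record };
}
```

Each fresh connection can add a record, so a real store likely needs rate limiting and expiry for unused clients.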

**Client priority order:** pre-registered → CIMD (if AS advertises `client_id_metadata_document_supported`) → DCR (if AS has `registration_endpoint`) → prompt user.
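
That order can be sketched as the decision a host makes after reading your AS metadata. The `ClientState` fields and `chooseRegistration` are hypothetical names, not any host's actual code.

```typescript
interface AsMetadata {
  client_id_metadata_document_supported?: boolean;
  registration_endpoint?: string;
}

// Hypothetical view of what the host already has.
interface ClientState {
  preRegisteredClientId?: string;
  metadataDocumentUrl?: string; // set only if the host publishes a CIMD document
}

type Registration = "pre-registered" | "cimd" | "dcr" | "prompt-user";

// The first matching rule wins.
function chooseRegistration(server: AsMetadata, client: ClientState): Registration {
  if (client.preRegisteredClientId) return "pre-registered";
  if (server.client_id_metadata_document_supported && client.metadataDocumentUrl) return "cimd";
  if (server.registration_endpoint) return "dcr";
  return "prompt-user";
}
```

Advertising both CIMD and DCR covers both kinds of host: one with a metadata document picks CIMD, one without falls through to DCR.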

---

## Hosting providers with built-in DCR/CIMD support

Several MCP-focused hosting providers handle the OAuth plumbing for you: you implement tool logic, they run the authorization server. Check their docs to confirm which of DCR and CIMD they currently support. If the user has no strong hosting preference, this is usually the fastest path to a working OAuth-protected server.

---

## Local servers and OAuth

Local stdio servers **can** do OAuth (open a browser, catch the redirect on a localhost port, stash the token in the OS keychain). It's fragile:

- Breaks in headless/remote environments
- Every user has to repeat the browser flow on their own machine
- No central token refresh or revocation

If OAuth is required, lean hard toward remote HTTP. If you *must* ship local + OAuth, the `@modelcontextprotocol/sdk` includes a localhost-redirect helper, and MCPB is the right packaging so at least the runtime is predictable.
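
For orientation, a sketch of the two ends of a localhost-redirect flow: building the browser URL (with PKCE and `state`) and checking the redirect that comes back. This is hand-written for illustration, not the SDK's API; the `/callback` path and all function names are hypothetical, and the HTTP listener and token request are omitted.

```typescript
import { createHash, randomBytes } from "node:crypto";

// PKCE S256: base64url(SHA-256(verifier)).
function s256(verifier: string): string {
  return createHash("sha256").update(verifier).digest("base64url");
}

// Hypothetical: returns the URL to open plus the secrets to keep in memory.
function startLogin(authorizeEndpoint: string, clientId: string, port: number) {
  const verifier = randomBytes(32).toString("base64url");
  const state = randomBytes(16).toString("base64url");
  const url = new URL(authorizeEndpoint);
  url.searchParams.set("response_type", "code");
  url.searchParams.set("client_id", clientId);
  url.searchParams.set("redirect_uri", `http://127.0.0.1:${port}/callback`); // assumed path
  url.searchParams.set("code_challenge", s256(verifier));
  url.searchParams.set("code_challenge_method", "S256");
  url.searchParams.set("state", state);
  return { url: url.toString(), verifier, state };
}

// Hypothetical: takes the request path the local listener received.
function parseCallback(requestPath: string, expectedState: string): string {
  const params = new URL(requestPath, "http://127.0.0.1").searchParams;
  if (params.get("state") !== expectedState) throw new Error("state mismatch");
  const code = params.get("code");
  if (!code) throw new Error(params.get("error") ?? "missing code");
  return code;
}
```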

---

## Token storage

| Deployment | Store tokens in |
|---|---|
| Remote, stateless | Nowhere: the host sends the bearer token on each request |
| Remote, stateful | Session store keyed by MCP session ID (Redis, etc.) |
| MCPB / local | OS keychain (`keytar` on Node, `keyring` on Python). **Never plaintext on disk.** |
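
A minimal sketch of the "remote, stateful" row, with a `Map` standing in for Redis. `SessionTokenStore` is a hypothetical name, and adding the user ID to the key is an extra precaution beyond what the table calls for.

```typescript
interface StoredToken {
  accessToken: string;
  expiresAtMs: number;
}

// Hypothetical in-memory stand-in for a shared session store.
class SessionTokenStore {
  private readonly entries = new Map<string, StoredToken>();

  // userId is assumed to come from the verified bearer token, so a leaked
  // session ID alone cannot read another user's entry.
  private key(userId: string, sessionId: string): string {
    return JSON.stringify([userId, sessionId]);
  }

  put(userId: string, sessionId: string, token: StoredToken): void {
    this.entries.set(this.key(userId, sessionId), token);
  }

  // Returns undefined for missing entries; evicts expired ones on read.
  get(userId: string, sessionId: string, nowMs: number = Date.now()): string | undefined {
    const key = this.key(userId, sessionId);
    const entry = this.entries.get(key);
    if (!entry) return undefined;
    if (entry.expiresAtMs <= nowMs) {
      this.entries.delete(key);
      return undefined;
    }
    return entry.accessToken;
  }
}
```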

---

## Token audience validation (spec MUST)

Validating "is this a valid bearer token" isn't enough. The spec requires validating "was this token minted *for this server*": the host names your server in the RFC 8707 `resource` parameter, and you check that the token's audience matches. A token issued for `api.other-service.com` must be rejected even if the signature checks out.
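
A minimal sketch of the audience check, assuming JWT access tokens whose signature a JWT library has already verified. The server URL and `assertAudience` are hypothetical; many JWT libraries offer this as a built-in verify option, which is the better choice when available.

```typescript
const THIS_SERVER = "https://mcp.example.com/mcp"; // hypothetical canonical URI

// Claims from a token whose signature is assumed to be verified already.
interface VerifiedClaims {
  aud?: string | string[];
}

// A JWT `aud` may be one string or an array; a missing `aud` is rejected.
function assertAudience(claims: VerifiedClaims, expected: string = THIS_SERVER): void {
  const audiences = typeof claims.aud === "string" ? [claims.aud] : claims.aud ?? [];
  if (!audiences.includes(expected)) {
    throw new Error("token was not issued for this server");
  }
}
```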

**Token passthrough is explicitly forbidden.** Never forward the token you received from the host to an upstream API. If your server needs to call another service, exchange the token for one issued for that service, or use the server's own credentials.
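
One way to do the exchange is RFC 8693 token exchange. This sketch assumes your authorization server supports that grant (many don't) and that your server is a confidential client of it; all function and parameter names are hypothetical.

```typescript
// Form body asking the AS for a new token scoped to the upstream service.
function exchangeBody(inboundToken: string, upstreamResource: string): URLSearchParams {
  return new URLSearchParams({
    grant_type: "urn:ietf:params:oauth:grant-type:token-exchange",
    subject_token: inboundToken,
    subject_token_type: "urn:ietf:params:oauth:token-type:access_token",
    resource: upstreamResource,
  });
}

// The inbound token goes only to the AS; the upstream sees the returned token.
async function exchangeToken(
  tokenEndpoint: string,
  clientId: string,
  clientSecret: string,
  inboundToken: string,
  upstreamResource: string,
): Promise<string> {
  const basic = btoa(`${encodeURIComponent(clientId)}:${encodeURIComponent(clientSecret)}`);
  const res = await fetch(tokenEndpoint, {
    method: "POST",
    headers: { Authorization: `Basic ${basic}` }, // assumed: client_secret_basic
    body: exchangeBody(inboundToken, upstreamResource),
  });
  if (!res.ok) throw new Error(`token exchange failed: ${res.status}`);
  const json = (await res.json()) as { access_token: string };
  return json.access_token;
}
```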

---

## SDK helpers — don't hand-roll

`@modelcontextprotocol/sdk/server/auth` ships:
- `mcpAuthRouter()` — Express router for the full OAuth AS surface (metadata, authorize, token)
- `bearerAuth` — middleware that validates bearer tokens against your verifier
- `proxyProvider` — forward auth to an upstream IdP

If you're wiring auth from scratch, check these first.
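
The piece you still write is the verifier that the bearer middleware calls. A minimal sketch follows; the `AuthInfo` shape is a local approximation of what the SDK is assumed to expect (check your installed version), and `introspect`, `toAuthInfo`, and `makeVerifier` are hypothetical.

```typescript
// Assumed approximation of the SDK's auth info type.
interface AuthInfo {
  token: string;
  clientId: string;
  scopes: string[];
  expiresAt: number; // seconds since the epoch
}

// Subset of an RFC 7662 introspection response.
interface Introspection {
  active: boolean;
  client_id?: string;
  scope?: string;
  exp?: number;
  aud?: string | string[];
}

// Rejects inactive, incomplete, or wrong-audience tokens, then maps the fields.
function toAuthInfo(token: string, info: Introspection, audience: string): AuthInfo {
  const audiences = typeof info.aud === "string" ? [info.aud] : info.aud ?? [];
  if (!info.active || !info.client_id || info.exp === undefined || !audiences.includes(audience)) {
    throw new Error("invalid token");
  }
  return {
    token,
    clientId: info.client_id,
    scopes: (info.scope ?? "").split(" ").filter(Boolean),
    expiresAt: info.exp,
  };
}

// `introspect` is a hypothetical call to your AS's introspection endpoint.
function makeVerifier(introspect: (token: string) => Promise<Introspection>, audience: string) {
  return {
    async verifyAccessToken(token: string): Promise<AuthInfo> {
      return toAuthInfo(token, await introspect(token), audience);
    },
  };
}
```

When wiring this into the middleware, throw the SDK's own invalid-token error type instead of a plain `Error`, since a generic error may surface as a `500` rather than a `401`.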
