# Deploy to Cloudflare Workers

Fastest path from zero to a live `https://` MCP URL. Free tier, no credit card to start, two commands to deploy.

**Trade-off:** This is a Workers-native scaffold, not a deploy target for the Express scaffold in `remote-http-scaffold.md`. The runtime is different: a Worker exports a `fetch` handler instead of starting a Node HTTP server. If you need portability across hosts, stick with Express. If you just want it live, start here.

---

## Bootstrap

```bash
npm create cloudflare@latest -- my-mcp-server \
  --template=cloudflare/ai/demos/remote-mcp-authless
cd my-mcp-server
```

This pulls a minimal template with the right deps (`agents`, `zod`) and a working `wrangler.jsonc`.

---

## `src/index.ts`

Replace the template's calculator example with your tools. Use `registerTool()`, the same API as in the Express scaffold (both use the SDK's `McpServer` class):

```typescript
import { McpServer } from "@modelcontextprotocol/sdk/server/mcp.js";
import { McpAgent } from "agents/mcp";
import { z } from "zod";

export class MyMCP extends McpAgent {
  server = new McpServer(
    { name: "my-service", version: "0.1.0" },
    { instructions: "Prefer search_items before get_item — IDs aren't guessable." },
  );

  async init() {
    this.server.registerTool(
      "search_items",
      {
        description: "Search items by keyword. Returns up to `limit` matches.",
        inputSchema: {
          query: z.string().describe("Search keywords"),
          limit: z.number().int().min(1).max(50).default(10),
        },
        annotations: { readOnlyHint: true },
      },
      async ({ query, limit }) => {
        const results = await upstreamApi.search(query, limit);
        return { content: [{ type: "text", text: JSON.stringify(results, null, 2) }] };
      },
    );
  }
}

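// Worker entry point: /mcp goes to the agent, everything else is a 404.
// `Env` is an ambient type generated by `npx wrangler types`.
export default {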
  fetch(request: Request, env: Env, ctx: ExecutionContext) {
    const url = new URL(request.url);
    if (url.pathname === "/mcp") {
      return MyMCP.serve("/mcp").fetch(request, env, ctx);
    }
    return new Response("Not found", { status: 404 });
  },
};
```

`McpAgent` is Cloudflare's wrapper. It handles the streamable-HTTP transport, session routing, and Durable Object plumbing. Your code only touches `this.server`, which is the same `McpServer` class from the SDK. Everything in `tool-design.md` and `server-capabilities.md` applies unchanged.
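
Since the `McpServer` API is shared, tool handlers can be written with no Workers dependency at all. A minimal sketch, assuming a hypothetical `SearchFn` signature for your backend and a hypothetical `makeSearchHandler` factory (`ToolResult` is a hand-written, text-only subset of the MCP tool result shape):

```typescript
// Text-only subset of an MCP tool result.
type ToolResult = {
  content: { type: "text"; text: string }[];
  isError?: boolean;
};

// Hypothetical signature for your backend's search call.
type SearchFn = (query: string, limit: number) => Promise<unknown[]>;

// Hypothetical factory: builds a handler with no runtime-specific imports.
function makeSearchHandler(search: SearchFn) {
  return async ({ query, limit }: { query: string; limit: number }): Promise<ToolResult> => {
    try {
      const results = await search(query, limit);
      return { content: [{ type: "text", text: JSON.stringify(results, null, 2) }] };
    } catch (err) {
      // Report upstream failures as a tool error the model can read.
      const message = err instanceof Error ? err.message : String(err);
      return { content: [{ type: "text", text: `Search failed: ${message}` }], isError: true };
    }
  };
}
```

Export it from a shared module and pass `makeSearchHandler(upstreamApi.search)` as the third argument to `registerTool()` in either scaffold.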

---

## `wrangler.jsonc`

The template ships this file. The Durable Objects block is **boilerplate**: `McpAgent` uses a Durable Object for session state. You don't interact with it directly.

```jsonc
{
  "name": "my-mcp-server",
  "main": "src/index.ts",
  "compatibility_date": "2025-03-10",
  "compatibility_flags": ["nodejs_compat"],
  "migrations": [{ "new_sqlite_classes": ["MyMCP"], "tag": "v1" }],
  "durable_objects": {
    "bindings": [{ "class_name": "MyMCP", "name": "MCP_OBJECT" }]
  }
}
```

If you rename the `MyMCP` class, update both `new_sqlite_classes` and `class_name` to match.
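
A rough sketch of a check that every bound `class_name` also appears in `new_sqlite_classes`, assuming the config is already parsed into an object; `unmigratedClasses` and `SearchMCP` are hypothetical names, and only the `new_sqlite_classes` migration key is modeled:

```typescript
// Only the wrangler.jsonc fields this check needs.
type WranglerConfig = {
  migrations: {
    tag: string;
    new_sqlite_classes?: string[];
  }[];
  durable_objects: { bindings: { name: string; class_name: string }[] };
};

// Hypothetical helper: returns bound classes that no migration declares.
function unmigratedClasses(config: WranglerConfig): string[] {
  const declared = new Set<string>();
  for (const migration of config.migrations) {
    for (const name of migration.new_sqlite_classes ?? []) declared.add(name);
  }
  return config.durable_objects.bindings
    .map((binding) => binding.class_name)
    .filter((name) => !declared.has(name));
}

// Half-finished rename: the binding changed, the migrations did not.
const missing = unmigratedClasses({
  migrations: [{ tag: "v1", new_sqlite_classes: ["MyMCP"] }],
  durable_objects: { bindings: [{ name: "MCP_OBJECT", class_name: "SearchMCP" }] },
});
console.log(missing); // [ 'SearchMCP' ]
```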

---

## Run and deploy

```bash
npx wrangler dev     # → http://localhost:8787/mcp
npx wrangler deploy  # → https://my-mcp-server.<account>.workers.dev/mcp
```

`wrangler deploy` prints the live URL. That's the URL users paste into Claude.
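
Before sharing the URL, you can smoke-test it with an MCP `initialize` request. A minimal sketch for Node 18+ that sends protocol version `2025-11-25`, assuming the server closes the response stream after replying and puts the JSON-RPC reply on a single SSE `data:` line. The three function names and the `clientInfo` values are hypothetical:

```typescript
// Hypothetical helper: builds the JSON-RPC `initialize` POST.
function initializeRequest(endpoint: string): Request {
  return new Request(endpoint, {
    method: "POST",
    headers: {
      "Content-Type": "application/json",
      // Streamable-HTTP clients must accept both JSON and SSE replies.
      Accept: "application/json, text/event-stream",
    },
    body: JSON.stringify({
      jsonrpc: "2.0",
      id: 1,
      method: "initialize",
      params: {
        protocolVersion: "2025-11-25",
        capabilities: {},
        clientInfo: { name: "smoke-test", version: "0.0.1" }, // hypothetical values
      },
    }),
  });
}

// Hypothetical helper: reads plain JSON, or the first non-empty SSE `data:` line.
function parseRpcBody(contentType: string, body: string): unknown {
  if (!contentType.includes("text/event-stream")) return JSON.parse(body);
  const data = body
    .split(/\r?\n/)
    .filter((line) => line.startsWith("data:"))
    .map((line) => line.slice("data:".length).trim())
    .find((payload) => payload.length > 0);
  if (data === undefined) throw new Error("No data in SSE response");
  return JSON.parse(data);
}

// Hypothetical helper: sends the request and returns the parsed reply.
async function smokeTest(endpoint: string): Promise<unknown> {
  const res = await fetch(initializeRequest(endpoint));
  if (!res.ok) throw new Error(`HTTP ${res.status}`);
  return parseRpcBody(res.headers.get("content-type") ?? "", await res.text());
}
```

With `wrangler dev` running, `await smokeTest("http://localhost:8787/mcp")` should return a reply whose `result.serverInfo.name` matches the name passed to `McpServer`.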

Secrets (upstream API keys): `npx wrangler secret put UPSTREAM_API_KEY`, then read `env.UPSTREAM_API_KEY` inside `init()`.
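
One way to use the secret, sketched under the assumption that the upstream takes a bearer token. The base URL, the `/search` path, the `q` and `limit` parameters, and `buildSearchRequest` are all hypothetical; swap in your API's real ones:

```typescript
// Hypothetical upstream; replace with your API's base URL.
const UPSTREAM_BASE_URL = "https://api.example.com";

type SecretEnv = { UPSTREAM_API_KEY?: string };

// Hypothetical helper: builds an authenticated search request from the Worker env.
function buildSearchRequest(env: SecretEnv, query: string, limit: number): Request {
  const apiKey = env.UPSTREAM_API_KEY;
  // Fail with a clear message instead of sending "Bearer undefined" upstream.
  if (!apiKey) throw new Error("UPSTREAM_API_KEY is not set");

  const url = new URL("/search", UPSTREAM_BASE_URL); // assumed path
  url.searchParams.set("q", query); // assumed parameter names
  url.searchParams.set("limit", String(limit));
  return new Request(url.toString(), { headers: { Authorization: `Bearer ${apiKey}` } });
}
```

Inside a tool handler registered in `init()`, call `await fetch(buildSearchRequest(env, query, limit))`.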

---

## OAuth

Cloudflare ships `@cloudflare/workers-oauth-provider` — a drop-in that handles the authorization server side (CIMD/DCR endpoints, token issuance, consent UI). It wraps your `McpAgent` and gates `/mcp` behind a token check. See `auth.md` for the protocol details; the CF template `cloudflare/ai/demos/remote-mcp-github-oauth` shows the wiring.
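
To show what "gates `/mcp`" means on the wire, here is a simplified bearer-token check. It is an illustration only, not the library's code: `requireBearer` and the synchronous `isValidToken` callback are hypothetical, and a real provider also issues tokens and looks them up in storage.

```typescript
// Hypothetical gate: returns a 401 Response to send, or null to let the request through.
function requireBearer(
  request: Request,
  isValidToken: (token: string) => boolean, // hypothetical; real lookups are usually async
): Response | null {
  // Only /mcp is protected; login and token routes must stay reachable without a token.
  if (new URL(request.url).pathname !== "/mcp") return null;

  const match = /^Bearer (.+)$/i.exec(request.headers.get("Authorization") ?? "");
  if (match && isValidToken(match[1])) return null;

  // 401 plus WWW-Authenticate tells the client it needs to obtain a token.
  return new Response("Unauthorized", {
    status: 401,
    headers: { "WWW-Authenticate": "Bearer" },
  });
}
```

Use the library for production rather than hand-rolling this check.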
