# Elicitation — spec-native user input

Elicitation lets a server pause mid-tool-call and ask the user for structured input. The client renders a native form (no iframe, no HTML), the user fills it in, and the server continues with the result.

**This is the right answer for simple input.** Widgets (`build-mcp-app`) are for when you need rich UI: charts, searchable lists, visual previews. If you just need a confirmation, a single choice, or a few form fields, elicitation is simpler, spec-native, and works in any host that advertises the elicitation capability.
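
On the wire, the pause is one extra JSON-RPC round trip: the server sends `elicitation/create` while the tool call is still open, and the client answers with an action plus optional content. A minimal sketch of that exchange, assuming form mode; the `id` value and the `confirmed` helper are illustrative, and the SDKs normally build these messages for you.

```python
# Server -> client, sent while the tool call is still in flight.
request = {
    "jsonrpc": "2.0",
    "id": 1,  # illustrative id
    "method": "elicitation/create",
    "params": {
        "mode": "form",
        "message": "Delete all items? This cannot be undone.",
        "requestedSchema": {
            "type": "object",
            "properties": {"confirm": {"type": "boolean", "title": "Confirm deletion"}},
            "required": ["confirm"],
        },
    },
}

# Client -> server, after the user submits the form.
response = {
    "jsonrpc": "2.0",
    "id": 1,
    "result": {"action": "accept", "content": {"confirm": True}},
}


def confirmed(req: dict, resp: dict) -> bool:
    """Hypothetical helper: True only if the user submitted the form with the box ticked."""
    if resp["id"] != req["id"]:
        raise ValueError("response does not match request")
    result = resp["result"]
    # "accept" only means the form was submitted; the value itself can still be False.
    return result["action"] == "accept" and result.get("content", {}).get("confirm") is True
```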

---

## ⚠️ Check capability first — support is new

Host support is very recent:

| Host | Status |
|---|---|
| Claude Code | ✅ since v2.1.76 (both `form` and `url` modes) |
| Claude Desktop | Unconfirmed; likely unsupported or only recently added |
| claude.ai | Unknown |

**The SDK throws `CapabilityNotSupported` if the client doesn't advertise elicitation.** There is no graceful degradation built in. You MUST check and have a fallback.
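
The check reads the `capabilities` object the client sent during initialization. A minimal sketch over the raw JSON shape, assuming clients list modes as `form` / `url` keys and that an empty `elicitation` object means form mode only; `supports_elicitation` is a hypothetical name, not an SDK function.

```python
from typing import Optional


def supports_elicitation(capabilities: Optional[dict], mode: str = "form") -> bool:
    """Hypothetical helper: does the client advertise the given elicitation mode?"""
    elicitation = (capabilities or {}).get("elicitation")
    if elicitation is None:
        return False  # capability not advertised: take the fallback path
    if not elicitation:
        # Assumption: an empty object is treated as form-only support.
        return mode == "form"
    return mode in elicitation
```

Compare against `None` rather than testing truthiness: `{}` is falsy in Python (unlike in JavaScript), so a bare `if elicitation:` would miss clients that advertise an empty object.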

### The canonical pattern

```typescript
server.registerTool("delete_all", {
  description: "Delete all items after confirmation",
  inputSchema: {},
}, async ({}, extra) => {
  const caps = server.getClientCapabilities();
  if (caps?.elicitation) {
    const r = await server.elicitInput({
      mode: "form",
      message: "Delete all items? This cannot be undone.",
      requestedSchema: {
        type: "object",
        properties: { confirm: { type: "boolean", title: "Confirm deletion" } },
        required: ["confirm"],
      },
    });
    if (r.action === "accept" && r.content?.confirm) {
      await deleteAll();
      return { content: [{ type: "text", text: "Deleted." }] };
    }
    return { content: [{ type: "text", text: "Cancelled." }] };
  }
  // Fallback: return text asking Claude to relay the question
  return { content: [{ type: "text", text: "Confirmation required. Please ask the user: 'Delete all items? This cannot be undone.' Then call this tool again with their answer." }] };
});
```

```python
# fastmcp
from fastmcp import Context
from fastmcp.exceptions import CapabilityNotSupported

@mcp.tool
async def delete_all(ctx: Context) -> str:
    try:
        result = await ctx.elicit("Delete all items? This cannot be undone.", response_type=bool)
        if result.action == "accept" and result.data:
            await do_delete()
            return "Deleted."
        return "Cancelled."
    except CapabilityNotSupported:
        return "Confirmation required. Ask the user to confirm deletion, then retry."
```

---

## Schema constraints

A form's `requestedSchema` is a deliberately limited subset of JSON Schema, so keep forms simple:

- **Flat objects only**: no nesting, no arrays of objects
- **Primitives only**: `string`, `number`, `integer`, `boolean`, `enum`
- String formats are limited to `email`, `uri`, `date`, `date-time`
- Set `title` and `description` on each property; they become the form's labels

If your data doesn't fit these constraints, that's the signal to escalate to a widget.
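
These rules are mechanical enough to lint before you send anything. A rough sketch, where a single-select enum is written as a `string` property with an `enum` key and the only arrays allowed are multi-select enums; `schema_problems` and the sample schemas are hypothetical.

```python
ALLOWED_TYPES = {"string", "number", "integer", "boolean"}
ALLOWED_FORMATS = {"email", "uri", "date", "date-time"}


def schema_problems(schema: dict) -> list:
    """Hypothetical linter: list reasons a schema doesn't fit a simple elicitation form."""
    problems = []
    if schema.get("type") != "object":
        problems.append("top level must be an object")
    for name, prop in schema.get("properties", {}).items():
        # Single-select enums are type "string", so they pass this check.
        # Multi-select enums are type "array" with "enum" or "anyOf" in their items.
        items = prop.get("items", {})
        multi_select = prop.get("type") == "array" and ("enum" in items or "anyOf" in items)
        if prop.get("type") not in ALLOWED_TYPES and not multi_select:
            problems.append(f"{name}: type must be primitive")
        fmt = prop.get("format")
        if fmt is not None and fmt not in ALLOWED_FORMATS:
            problems.append(f"{name}: unsupported format {fmt}")
        if "title" not in prop:
            problems.append(f"{name}: missing title")
    return problems


flat = {
    "type": "object",
    "properties": {
        "email": {"type": "string", "format": "email", "title": "Email"},
        "color": {"type": "string", "enum": ["red", "green", "blue"], "title": "Color"},
    },
}
nested = {
    "type": "object",
    "properties": {"address": {"type": "object", "title": "Address"}},
}
```

An empty list means the schema passes these checks; a "type must be primitive" entry is the cue to flatten the data or switch to a widget.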

---

## Three-state response

| Action | Meaning | `content` present? |
|---|---|---|
| `accept` | User submitted the form | ✅ validated against your schema |
| `decline` | User explicitly said no | ❌ |
| `cancel` | User dismissed (escape, clicked away) | ❌ |

Treat `decline` and `cancel` differently when the distinction matters: `decline` is intentional, while `cancel` might be accidental.
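
One way to act on that difference is to re-ask after a `cancel` but stop immediately on a `decline`. A minimal sketch, assuming `elicit` is any async callable returning the raw result dict; `ask_with_retry`, `scripted`, and the two-attempt limit are illustrative choices, not SDK behavior.

```python
import asyncio
from typing import Awaitable, Callable


async def ask_with_retry(
    elicit: Callable[[], Awaitable[dict]], max_attempts: int = 2
) -> dict:
    """Hypothetical helper: retry on cancel, return at once on accept or decline."""
    result = {"action": "cancel"}
    for _ in range(max_attempts):
        result = await elicit()
        if result["action"] != "cancel":
            break  # the user made a deliberate choice; don't ask again
    return result


def scripted(*results: dict) -> Callable[[], Awaitable[dict]]:
    """Stand-in for a real client: replays the given results in order."""
    queue = iter(results)

    async def elicit() -> dict:
        return next(queue)

    return elicit


# A dismissed form is shown once more; the second answer is the one returned.
outcome = asyncio.run(ask_with_retry(scripted(
    {"action": "cancel"},
    {"action": "accept", "content": {"confirm": True}},
)))
```

Keep the attempt limit low so a user who is deliberately dismissing the form isn't prompted repeatedly.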

The TS SDK's `server.elicitInput()` auto-validates `accept` responses against your schema via Ajv. fastmcp's `ctx.elicit()` returns a typed discriminated union (`AcceptedElicitation[T] | DeclinedElicitation | CancelledElicitation`).
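
Because the schemas are flat, validating an `accept` payload mostly comes down to required keys, primitive types, and enum membership. A simplified hand-rolled sketch of those three checks (not Ajv and not either SDK's code; it skips formats and length or range limits); both function names are hypothetical.

```python
def matches_type(json_type: str, value) -> bool:
    """Hypothetical helper: does a decoded JSON value fit a primitive schema type?"""
    if json_type == "boolean":
        return isinstance(value, bool)
    if isinstance(value, bool):
        return False  # bool subclasses int in Python, so rule it out before numeric checks
    if json_type == "string":
        return isinstance(value, str)
    if json_type == "integer":
        return isinstance(value, int) or (isinstance(value, float) and value.is_integer())
    if json_type == "number":
        return isinstance(value, (int, float))
    return False


def content_errors(schema: dict, content: dict) -> list:
    """Hypothetical helper: list the ways `content` violates a flat schema."""
    errors = [f"{n}: required" for n in schema.get("required", []) if n not in content]
    for name, value in content.items():
        prop = schema.get("properties", {}).get(name)
        if prop is None:
            continue  # unknown keys are ignored in this sketch
        if not matches_type(prop["type"], value):
            errors.append(f"{name}: expected {prop['type']}")
        elif "enum" in prop and value not in prop["enum"]:
            errors.append(f"{name}: not an allowed option")
    return errors
```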

---

## fastmcp response_type shorthand

```python
from dataclasses import dataclass

from fastmcp import Context

@dataclass
class ContactInfo:
    name: str
    email: str

async def examples(ctx: Context) -> None:  # illustrative wrapper; call these from inside a tool
    await ctx.elicit("Pick a color", response_type=["red", "green", "blue"])  # enum
    await ctx.elicit("Enter email", response_type=str)                         # string
    await ctx.elicit("Confirm?", response_type=bool)                           # boolean
    await ctx.elicit("Contact details", response_type=ContactInfo)             # flat dataclass
```

Accepts: primitives, `list[str]` (becomes enum), dataclass, TypedDict, Pydantic BaseModel. All must be flat.
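
To see why flatness matters, it helps to picture how a dataclass could map onto a `requestedSchema`. This is a conceptual sketch, not fastmcp's implementation; `dataclass_to_schema`, the derived titles, and the rule that fields without defaults are required are all assumptions.

```python
from dataclasses import MISSING, dataclass, fields
from typing import get_type_hints

JSON_TYPES = {str: "string", int: "integer", float: "number", bool: "boolean"}


def dataclass_to_schema(cls) -> dict:
    """Hypothetical converter: flat dataclass -> elicitation-style JSON Schema."""
    hints = get_type_hints(cls)
    properties, required = {}, []
    for f in fields(cls):
        json_type = JSON_TYPES.get(hints[f.name])
        if json_type is None:
            # Nested types have no primitive equivalent, so they can't be form fields.
            raise TypeError(f"{f.name} is not a primitive field")
        properties[f.name] = {"type": json_type, "title": f.name.replace("_", " ").title()}
        # Assumption: a field with no default is required.
        if f.default is MISSING and f.default_factory is MISSING:
            required.append(f.name)
    return {"type": "object", "properties": properties, "required": required}


@dataclass
class ContactInfo:
    name: str
    email: str


schema = dataclass_to_schema(ContactInfo)
```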

---

## Security

**MUST NOT request passwords, API keys, or tokens via elicitation** — spec requirement. Those go through OAuth or `user_config` with `sensitive: true` (MCPB), not runtime forms.
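
A cheap guard in tests or CI can catch the obvious slips. A heuristic sketch, assuming secret fields give themselves away in their name, title, or description; `sensitive_fields` and the keyword list are hypothetical, and passing this check does not by itself make a form compliant.

```python
import re

# Illustrative keyword list; extend it for your domain.
SENSITIVE = re.compile(r"password|passwd|api[\s_-]?key|token|secret", re.IGNORECASE)


def sensitive_fields(schema: dict) -> list:
    """Hypothetical check: names of properties that look like they ask for a credential."""
    flagged = []
    for name, prop in schema.get("properties", {}).items():
        text = " ".join([name, prop.get("title", ""), prop.get("description", "")])
        if SENSITIVE.search(text):
            flagged.append(name)
    return flagged
```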

---

## When to escalate to widgets

Elicitation handles: confirm dialogs, enum pickers, short flat forms.

Reach for `build-mcp-app` widgets when you need:
- Nested or complex data structures
- Scrollable/searchable lists (100+ items)
- Visual preview before choosing (image thumbnails, file tree)
- Live-updating progress or streaming content
- Custom layouts, charts, maps
