# Remote Streamable-HTTP MCP Server: Scaffold

Minimal working servers in both recommended frameworks (the TypeScript SDK and FastMCP). Start here, then add tools.

---

## TypeScript SDK (`@modelcontextprotocol/sdk`)

```bash
npm init -y
npm install @modelcontextprotocol/sdk zod express
npm install -D typescript @types/express @types/node tsx
```

**`src/server.ts`**

```typescript
import { McpServer } from "@modelcontextprotocol/sdk/server/mcp.js";
import { StreamableHTTPServerTransport } from "@modelcontextprotocol/sdk/server/streamableHttp.js";
import express from "express";
import { z } from "zod";

const server = new McpServer(
  { name: "my-service", version: "0.1.0" },
  { instructions: "Prefer search_items before calling get_item directly — IDs aren't guessable." },
);

// Pattern A: one tool per action
server.registerTool(
  "search_items",
  {
    description: "Search items by keyword. Returns up to `limit` matches ranked by relevance.",
    inputSchema: {
      query: z.string().describe("Search keywords"),
      limit: z.number().int().min(1).max(50).default(10),
    },
    annotations: { readOnlyHint: true },
  },
  async ({ query, limit }, extra) => {
    // extra.signal is an AbortSignal — check it in long loops for cancellation
    const results = await upstreamApi.search(query, limit);
    return {
      content: [{ type: "text", text: JSON.stringify(results, null, 2) }],
    };
  },
);

server.registerTool(
  "get_item",
  {
    description: "Fetch a single item by its ID.",
    inputSchema: { id: z.string() },
    annotations: { readOnlyHint: true },
  },
  async ({ id }) => {
    const item = await upstreamApi.get(id);
    return { content: [{ type: "text", text: JSON.stringify(item) }] };
  },
);

// Streamable HTTP transport (stateless mode — simplest)
const app = express();
app.use(express.json());

app.post("/mcp", async (req, res) => {
  const transport = new StreamableHTTPServerTransport({
    sessionIdGenerator: undefined, // stateless
  });
  res.on("close", () => transport.close());
  await server.connect(transport);
  await transport.handleRequest(req, res, req.body);
});

app.listen(process.env.PORT ?? 3000);
```

**Stateless vs stateful:** `src/server.ts` sets `sessionIdGenerator: undefined` and creates a fresh transport per request, so no session survives between calls. That is fine for most API-wrapping servers. If tools need to share state across calls in a session (rare), keep a map of transports keyed by session ID; see the SDK's `examples/server/simpleStreamableHttp.ts`.
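
A minimal sketch of the routing logic behind a session-keyed map, kept free of SDK imports so the decisions are visible. `SessionMap` and its methods are hypothetical names, not SDK APIs; the status codes follow the Streamable HTTP rules for the `Mcp-Session-Id` header in protocol versions `2025-03-26` through `2025-11-25` (400 when it is missing, 404 when the session is unknown). Sessions are not part of the `2026-07-28` revision.

```typescript
type SessionRoute<T> =
  | { kind: "ok"; sessionId: string; transport: T }
  | { kind: "error"; status: number; message: string };

// Hypothetical helper: T stands in for whatever transport object you keep per session
class SessionMap<T> {
  private sessions = new Map<string, T>();
  private newId: () => string;
  private newTransport: (id: string) => T;

  constructor(newId: () => string, newTransport: (id: string) => T) {
    this.newId = newId;
    this.newTransport = newTransport;
  }

  // sessionId is the Mcp-Session-Id request header; method is the JSON-RPC method
  route(sessionId: string | undefined, method: string): SessionRoute<T> {
    if (sessionId !== undefined) {
      const transport = this.sessions.get(sessionId);
      if (transport === undefined) {
        // 404 tells the client to start over with a new initialize request
        return { kind: "error", status: 404, message: "Unknown session" };
      }
      return { kind: "ok", sessionId, transport };
    }
    // Only initialize may arrive without a session ID
    if (method !== "initialize") {
      return { kind: "error", status: 400, message: "Missing Mcp-Session-Id" };
    }
    const id = this.newId();
    const transport = this.newTransport(id);
    this.sessions.set(id, transport);
    return { kind: "ok", sessionId: id, transport };
  }

  // Call on DELETE /mcp or when the transport closes, so the map does not grow forever
  close(sessionId: string): boolean {
    return this.sessions.delete(sessionId);
  }
}
```

Pass an unguessable generator such as `randomUUID` from `node:crypto` as `newId`. The map lives in process memory, so multiple replicas need sticky routing.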

---

## FastMCP 3.x (Python)

```bash
pip install fastmcp
```

**`server.py`**

```python
from fastmcp import FastMCP

mcp = FastMCP(
    name="my-service",
    instructions="Prefer search_items before calling get_item directly — IDs aren't guessable.",
)

@mcp.tool(annotations={"readOnlyHint": True})
def search_items(query: str, limit: int = 10) -> list[dict]:
    """Search items by keyword. Returns up to `limit` matches ranked by relevance."""
    return upstream_api.search(query, limit)

@mcp.tool(annotations={"readOnlyHint": True})
def get_item(id: str) -> dict:
    """Fetch a single item by its ID."""
    return upstream_api.get(id)

if __name__ == "__main__":
    mcp.run(transport="http", host="0.0.0.0", port=3000)
```

FastMCP derives each tool's JSON Schema from the type hints and uses the docstring as the tool description. Keep docstrings terse and action-oriented: they land in Claude's context window verbatim.

---

## Search + execute pattern (large API surface)

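When wrapping 50+ endpoints, don't register one tool per endpoint: every tool definition costs context. Register two tools instead, one to discover actions and one to run them: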

```typescript
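// Register these on your McpServer instance in place of the per-action tools.
// loadActionCatalog, rankActions, validate, and dispatch are placeholders you supply.
const CATALOG = loadActionCatalog(); // { id, description, paramSchema }[]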

server.registerTool(
  "search_actions",
  {
    description: "Find available actions matching an intent. Call this first to discover what's possible. Returns action IDs, descriptions, and parameter schemas.",
    inputSchema: { intent: z.string().describe("What you want to do, in plain English") },
    annotations: { readOnlyHint: true },
  },
  async ({ intent }) => {
    const matches = rankActions(CATALOG, intent).slice(0, 10);
    return { content: [{ type: "text", text: JSON.stringify(matches, null, 2) }] };
  },
);

server.registerTool(
  "execute_action",
  {
    description: "Execute an action by ID. Get the ID and params schema from search_actions first.",
    inputSchema: {
      action_id: z.string(),
      params: z.record(z.unknown()),
    },
  },
  async ({ action_id, params }) => {
    const action = CATALOG.find(a => a.id === action_id);
    if (!action) throw new Error(`Unknown action: ${action_id}`);
    validate(params, action.paramSchema);
    const result = await dispatch(action, params);
    return { content: [{ type: "text", text: JSON.stringify(result) }] };
  },
);
```
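
`execute_action` accepts arbitrary `params`, so `validate` is the only check between the model and the upstream API. A minimal sketch, assuming `paramSchema` is a flat object of primitive types (the `ParamSchema` shape is hypothetical); for full JSON Schema, a validator library is the safer choice.

```typescript
// Assumed shape: a small subset of JSON Schema (flat, primitives only)
type ParamSchema = {
  properties: Record<string, { type: "string" | "number" | "boolean" }>;
  required?: string[];
};

const hasOwn = (obj: object, key: string): boolean =>
  Object.prototype.hasOwnProperty.call(obj, key);

function validate(params: Record<string, unknown>, schema: ParamSchema): void {
  const problems: string[] = [];
  for (const name of schema.required ?? []) {
    if (!hasOwn(params, name)) problems.push(`missing required param: ${name}`);
  }
  for (const name of Object.keys(params)) {
    if (!hasOwn(schema.properties, name)) {
      problems.push(`unknown param: ${name}`);
    } else if (typeof params[name] !== schema.properties[name].type) {
      problems.push(`${name} must be a ${schema.properties[name].type}`);
    }
  }
  // Report every problem at once so the caller can fix them in a single retry
  if (problems.length > 0) throw new Error(`Invalid params: ${problems.join("; ")}`);
}
```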

`rankActions` can start as simple keyword matching. Upgrade to embeddings if keyword search misses relevant actions or surfaces irrelevant ones.
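
One possible keyword version, as a sketch: score each action by term overlap with the intent. The `tokenize` helper, the weights (2 for an ID match, 1 for a description match), and the sample catalog are all assumptions.

```typescript
type Action = { id: string; description: string; paramSchema: unknown };

// Lowercase, split on non-alphanumerics (including "_"), drop terms of 1-2 chars
function tokenize(text: string): string[] {
  return text.toLowerCase().split(/[^a-z0-9]+/).filter((t) => t.length > 2);
}

function rankActions(catalog: Action[], intent: string): Action[] {
  const terms = Array.from(new Set(tokenize(intent)));
  return catalog
    .map((action) => {
      const idTerms = new Set(tokenize(action.id));
      const descTerms = new Set(tokenize(action.description));
      // Assumed weights: a hit in the ID counts double
      const score = terms.reduce(
        (sum, t) => sum + (idTerms.has(t) ? 2 : 0) + (descTerms.has(t) ? 1 : 0),
        0,
      );
      return { action, score };
    })
    .filter((r) => r.score > 0)
    .sort((a, b) => b.score - a.score)
    .map((r) => r.action);
}

// Hypothetical catalog
const sample: Action[] = [
  { id: "list_invoices", description: "List invoices for a customer", paramSchema: {} },
  { id: "create_invoice", description: "Create a new invoice", paramSchema: {} },
  { id: "delete_user", description: "Delete a user account", paramSchema: {} },
];
const ranked = rankActions(sample, "create an invoice").map((a) => a.id); // ["create_invoice"]
```

There is no stemming, so `invoice` does not match `invoices` and `list_invoices` drops out. Misses like that are the cue to add stemming or move to embeddings.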

---

## Test it

The MCP Inspector connects to any transport and lets you poke tools interactively.

```bash
# Interactive: opens a UI on localhost:6274
npx @modelcontextprotocol/inspector
# → select "Streamable HTTP", paste http://localhost:3000/mcp, Connect
```

For scripted checks (CI, smoke tests):

```bash
npx @modelcontextprotocol/inspector --cli http://localhost:3000/mcp \
  --transport http --method tools/list

npx @modelcontextprotocol/inspector --cli http://localhost:3000/mcp \
  --transport http --method tools/call --tool-name search_items --tool-arg query=test
```
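
The same smoke test can be sketched without the Inspector, which also shows the wire format: the client must accept both JSON and SSE, and the reply may arrive as either. This assumes a stateless server and Node 18+ for global `fetch`; `parseRpcBody`, `rpc`, `smokeTest`, and the protocol version string are illustrative choices.

```typescript
type RpcResponse = { id?: number; result?: any; error?: { code: number; message: string } };

// Pull the response matching `id` out of a JSON or SSE body
function parseRpcBody(contentType: string, body: string, id: number): RpcResponse {
  if (!contentType.includes("text/event-stream")) return JSON.parse(body);
  for (const event of body.split(/\r?\n\r?\n/)) {
    const data = event
      .split(/\r?\n/)
      .filter((line) => line.startsWith("data:"))
      .map((line) => line.slice(5).trim())
      .join("\n");
    if (!data) continue;
    const msg = JSON.parse(data);
    // Skip notifications and server requests that may precede the response
    if (msg.id === id && ("result" in msg || "error" in msg)) return msg;
  }
  throw new Error(`No response for request ${id}`);
}

async function rpc(url: string, id: number, method: string, params?: object) {
  const res = await fetch(url, {
    method: "POST",
    headers: {
      "Content-Type": "application/json",
      Accept: "application/json, text/event-stream",
    },
    body: JSON.stringify({ jsonrpc: "2.0", id, method, params }),
  });
  const msg = parseRpcBody(res.headers.get("content-type") ?? "", await res.text(), id);
  if (msg.error) throw new Error(`${method}: ${msg.error.message}`);
  return msg.result;
}

// Returns the registered tool names; rejects if either call fails
async function smokeTest(url: string): Promise<string[]> {
  await rpc(url, 1, "initialize", {
    protocolVersion: "2025-06-18", // assumed; use a version your server supports
    capabilities: {},
    clientInfo: { name: "smoke-test", version: "0.0.0" },
  });
  const { tools } = await rpc(url, 2, "tools/list");
  return tools.map((t: { name: string }) => t.name);
}
```

Call `smokeTest("http://localhost:3000/mcp")` in CI. A stateful server would also need the `Mcp-Session-Id` response header echoed on later requests.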

---

## Connect users

Once the server is deployed, users add its URL directly; there is no install step.

| Surface | How |
|---|---|
| **Claude Code** | `claude mcp add --transport http <name> <url>` (add `--scope user` for global, `--header "Authorization: Bearer ..."` for auth) |
| **Claude Desktop / Claude.ai** | Settings → Connectors → Add custom connector. **Not** `claude_desktop_config.json`: remote servers configured there are ignored. |
| **Connector directory** | Anthropic maintains a submission guide for listing in the public connector directory. |

---

## Deploy

**Fastest path:** Cloudflare Workers. Two commands take you from zero to a live `https://` URL on the free tier, using a Workers-native scaffold (not Express). → `deploy-cloudflare-workers.md`

**This Express scaffold** runs on any Node host: Render, Railway, Fly.io, a VPS. Containerize it (`node:20-slim`, copy, `npm ci`, compile to `dist/` with `tsc`, `node dist/server.js`) and ship. FastMCP works the same way with a Python base image.
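
A minimal Dockerfile for the Express scaffold might look like this, assuming a committed `package-lock.json` and a `tsconfig.json` with `rootDir: "src"` and `outDir: "dist"` (the scaffold does not create the latter).

```dockerfile
FROM node:20-slim
WORKDIR /app

# Install first so this layer is cached until dependencies change
COPY package.json package-lock.json ./
RUN npm ci

# Assumes tsconfig.json compiles src/ to dist/; dev dependencies are dropped afterwards
COPY tsconfig.json ./
COPY src ./src
RUN npx tsc && npm prune --omit=dev

ENV NODE_ENV=production
EXPOSE 3000
USER node
CMD ["node", "dist/server.js"]
```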

---

## Deployment checklist

- [ ] `POST /mcp` responds to `initialize` with server capabilities
- [ ] `tools/list` returns your tools with complete schemas
- [ ] Errors come back as structured MCP (JSON-RPC) errors, not HTTP 500s with HTML bodies
- [ ] CORS headers set if browser clients will connect
- [ ] `Origin` header validated on `/mcp` (a spec MUST; prevents DNS rebinding attacks)
- [ ] `MCP-Protocol-Version` header honored (return 400 for unsupported versions)
- [ ] `instructions` field set if tool-use needs hints
- [ ] Health check endpoint separate from `/mcp` (hosts poll it)
- [ ] Secrets from env vars, never hardcoded
- [ ] If OAuth: CIMD or DCR endpoint implemented (see `auth.md`)
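
The `Origin` and `MCP-Protocol-Version` items can be sketched as one pre-check that returns a structured error. `checkMcpHeaders`, the allowlist, and the version set are assumptions; check whether your SDK version already enforces either rule before duplicating it.

```typescript
// Assumed values: replace with your browser origins and the versions your SDK supports
const ALLOWED_ORIGINS = new Set(["https://app.example.com"]);
const SUPPORTED_VERSIONS = new Set(["2025-03-26", "2025-06-18"]);

type Rejection = {
  status: number;
  body: { jsonrpc: "2.0"; error: { code: number; message: string }; id: null };
};

// -32000 is in JSON-RPC's implementation-defined server error range
const reject = (status: number, message: string): Rejection => ({
  status,
  body: { jsonrpc: "2.0", error: { code: -32000, message }, id: null },
});

// Returns null when the request may proceed
function checkMcpHeaders(origin?: string, protocolVersion?: string): Rejection | null {
  // Non-browser clients usually send no Origin, so only a present, unlisted one is refused
  if (origin !== undefined && !ALLOWED_ORIGINS.has(origin)) {
    return reject(403, `Origin not allowed: ${origin}`);
  }
  // The header is normally absent on initialize, so only a present, unknown value is refused
  if (protocolVersion !== undefined && !SUPPORTED_VERSIONS.has(protocolVersion)) {
    return reject(400, `Unsupported protocol version: ${protocolVersion}`);
  }
  return null;
}
```

In Express, call `checkMcpHeaders(req.get("origin"), req.get("mcp-protocol-version"))` at the top of the `/mcp` handler and send `res.status(r.status).json(r.body)` when the result `r` is non-null.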
