# Resources & Prompts — the other two primitives

MCP defines three server-side primitives. Tools are model-controlled (Claude decides when to call them). The other two are different:

- **Resources** are application-controlled — the host decides what to pull into context
- **Prompts** are user-controlled — surfaced as slash commands or menu items

Most servers only need tools. Reach for these when the shape of your integration doesn't fit "Claude calls a function."

---

## Resources

A resource is data identified by a URI. Unlike a tool, it's not *called* — it's *read*. The host browses available resources and decides which to load into context.
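
The browse-then-read split is easiest to see at the JSON-RPC level. This is a minimal sketch without an SDK, assuming a hypothetical in-memory `RESOURCES` registry, a hypothetical `handle` dispatcher, and made-up settings data. It skips pagination and initialization.

```python
import json

# Hypothetical registry: URI -> metadata plus a callable that produces the content.
RESOURCES = {
    "config://app/settings": {
        "name": "config",
        "mimeType": "application/json",
        "read": lambda: json.dumps({"theme": "dark"}),  # hypothetical settings
    },
}


def handle(request: dict) -> dict:
    """Hypothetical dispatcher for the browse and read methods."""
    reply = {"jsonrpc": "2.0", "id": request["id"]}
    method = request["method"]
    if method == "resources/list":
        # Browsing returns metadata only; no content is produced yet.
        reply["result"] = {
            "resources": [
                {"uri": uri, "name": entry["name"], "mimeType": entry["mimeType"]}
                for uri, entry in RESOURCES.items()
            ]
        }
    elif method == "resources/read":
        uri = request["params"]["uri"]
        entry = RESOURCES.get(uri)
        if entry is None:
            reply["error"] = {"code": -32602, "message": "Resource not found"}
        else:
            # Content is produced only when the host asks for this URI.
            reply["result"] = {
                "contents": [
                    {"uri": uri, "mimeType": entry["mimeType"], "text": entry["read"]()}
                ]
            }
    else:
        reply["error"] = {"code": -32601, "message": "Method not found"}
    return reply
```

Because listing never runs a reader, it stays cheap even when the underlying data is large.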

**When a resource beats a tool:**
- Large reference data (docs, schemas, configs) that Claude should be able to browse
- Content that changes independently of conversation (log files, live data)
- Anything where "Claude decides to fetch" is the wrong mental model

**When a tool is better:**
- The operation has side effects
- The result depends on parameters Claude chooses
- You want Claude (not the host UI) to decide when to pull it in

### Static resources

```typescript
// TypeScript SDK
server.registerResource(
  "config",
  "config://app/settings",
  { name: "App Settings", description: "Current configuration", mimeType: "application/json" },
  async (uri) => ({
    contents: [{ uri: uri.href, mimeType: "application/json", text: JSON.stringify(config) }],
  }),
);
```

```python
# fastmcp
@mcp.resource("config://app/settings")
def get_settings() -> str:
    """Current application configuration."""
    return json.dumps(config)
```

### Dynamic resources (URI templates)

RFC 6570 templates let one registration serve many URIs:

```typescript
import { ResourceTemplate } from "@modelcontextprotocol/sdk/server/mcp.js";

server.registerResource(
  "file",
  new ResourceTemplate("file:///{path}", { list: undefined }),
  { name: "File", description: "Read a file from the workspace" },
  async (uri, { path }) => ({
    contents: [{ uri: uri.href, text: await fs.readFile(path, "utf8") }],
  }),
);
```

```python
@mcp.resource("file:///{path}")
def read_file(path: str) -> str:
    return Path(path).read_text()
```
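
The `path` variable comes from the client, so a value like `../secret.txt` can point outside the workspace. One way to confine it is to resolve the path and check containment before reading. A minimal sketch, assuming Python 3.9+; `resolve_in_root` and its `root` parameter are hypothetical names, not SDK features.

```python
from pathlib import Path


def resolve_in_root(root: Path, requested: str) -> Path:
    """Hypothetical helper: map a client-supplied path to a location under `root`."""
    root = root.resolve()
    # resolve() collapses ".." and follows symlinks, so the check sees the real location.
    # An absolute `requested` replaces `root` in the join and is rejected if it lands outside.
    target = (root / requested).resolve()
    if not target.is_relative_to(root):
        raise ValueError(f"path escapes the workspace: {requested}")
    return target
```

A handler would then read `resolve_in_root(root, path)` instead of `Path(path)`.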

### Subscriptions

Resources can notify the client when they change. Declare `subscribe: true` in capabilities, then emit `notifications/resources/updated`. The host re-reads. Useful for log tails, live dashboards, watched files.
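
The server has to track who is watching which URI. A minimal sketch of that bookkeeping, assuming a hypothetical `Subscriptions` class, string subscription IDs, and a `send` callback standing in for whatever transport or SDK call delivers notifications.

```python
from collections import defaultdict
from typing import Callable

# Declared in the server's capabilities.
CAPABILITIES = {"resources": {"subscribe": True}}


class Subscriptions:
    """Hypothetical tracker mapping each URI to the subscriptions watching it."""

    def __init__(self, send: Callable[[str, dict], None]) -> None:
        self._send = send  # assumed signature: send(subscription_id, message)
        self._watchers = defaultdict(set)

    def subscribe(self, subscription_id: str, uri: str) -> None:
        """Call for each URI in `notifications.resourceSubscriptions` when handling `subscriptions/listen`."""
        self._watchers[uri].add(subscription_id)

    def unsubscribe(self, subscription_id: str, uri: str) -> None:
        """Call when the subscription is cancelled."""
        self._watchers[uri].discard(subscription_id)

    def changed(self, uri: str) -> None:
        """Notify each subscription watching `uri`."""
        for subscription_id in sorted(self._watchers.get(uri, ())):
            # A notification has no `id` and carries the URI, not the new content.
            self._send(subscription_id, {
                "jsonrpc": "2.0",
                "method": "notifications/resources/updated",
                "params": {
                    "_meta": {"io.modelcontextprotocol/subscriptionId": subscription_id},
                    "uri": uri,
                },
            })
```

Sending the URI rather than the new content keeps notifications small and leaves the decision to re-read with the host.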

---

## Prompts

A prompt is a parameterized message template. The host surfaces it as a slash command or menu item. The user picks it, fills in arguments, and the resulting messages land in the conversation.

**When to use:** canned workflows users run repeatedly, such as `/summarize-thread`, `/draft-reply`, or `/explain-error`. They take very little code and save users from retyping the same instructions.

```typescript
import { z } from "zod";

server.registerPrompt(
  "summarize",
  {
    title: "Summarize document",
    description: "Generate a concise summary of the given text",
    argsSchema: { text: z.string(), max_words: z.string().optional() },
  },
  ({ text, max_words }) => ({
    messages: [{
      role: "user",
      content: { type: "text", text: `Summarize in ${max_words ?? "100"} words:\n\n${text}` },
    }],
  }),
);
```

```python
@mcp.prompt
def summarize(text: str, max_words: str = "100") -> str:
    """Generate a concise summary of the given text."""
    return f"Summarize in {max_words} words:\n\n{text}"
```
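
Both registrations boil down to two payloads: a definition the host shows via `prompts/list`, and the messages it receives from `prompts/get`. A rough sketch of those shapes for `summarize`; `SUMMARIZE` and `get_summarize` are hypothetical names, and an SDK would normally generate this for you.

```python
# Hypothetical constant: one entry of the `prompts/list` result.
SUMMARIZE = {
    "name": "summarize",
    "description": "Generate a concise summary of the given text",
    "arguments": [
        {"name": "text", "required": True},
        {"name": "max_words", "required": False},
    ],
}


def get_summarize(arguments: dict) -> dict:
    """Hypothetical handler: build the `prompts/get` result from string arguments."""
    missing = [
        arg["name"]
        for arg in SUMMARIZE["arguments"]
        if arg["required"] and arg["name"] not in arguments
    ]
    if missing:
        raise ValueError(f"missing required arguments: {', '.join(missing)}")
    max_words = arguments.get("max_words", "100")  # same default as the registrations
    prompt = f"Summarize in {max_words} words:\n\n{arguments['text']}"
    return {
        "description": SUMMARIZE["description"],
        "messages": [{"role": "user", "content": {"type": "text", "text": prompt}}],
    }
```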

**Constraints:**
- Arguments are **string-only** on the wire (no numbers, booleans, or objects), so convert them inside the handler
- The result is a `messages[]` array that can include embedded resources and images, not just text (fastmcp wraps a plain `str` return as a single user message)
- Keep handlers free of side effects: the handler builds messages and shouldn't *do* anything else
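
These constraints can be combined in one handler. A minimal sketch of an `/explain-error` style prompt that converts string arguments and embeds a resource; `explain_error`, all of its parameters, and the prompt wording are hypothetical.

```python
def explain_error(log_uri: str, log_text: str,
                  max_lines: str = "20", verbose: str = "false") -> list:
    """Hypothetical prompt handler: every argument arrives as a string."""
    limit = int(max_lines)  # raises ValueError on non-numeric input
    if limit < 1:
        raise ValueError("max_lines must be at least 1")
    # Compare explicitly: bool("false") is True because the string is non-empty.
    detailed = verbose.strip().lower() == "true"

    tail = "\n".join(log_text.splitlines()[-limit:])  # keep only the last `limit` lines
    style = "in detail" if detailed else "briefly"
    return [
        {"role": "user",
         "content": {"type": "text", "text": f"Explain the error in this log {style}."}},
        # Embedded resource: the content travels with its URI and MIME type.
        {"role": "user",
         "content": {"type": "resource",
                     "resource": {"uri": log_uri, "mimeType": "text/plain", "text": tail}}},
    ]
```

The handler only shapes its inputs into messages, so calling it twice with the same arguments gives the same result.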

---

## Quick decision table

| You want to... | Use |
|---|---|
| Let Claude fetch something on demand, with parameters | **Tool** |
| Expose browsable context (files, docs, schemas) | **Resource** |
| Expose a dynamic family of things (`db://{table}`) | **Resource template** |
| Give users a one-click workflow | **Prompt** |
| Ask the user something mid-tool | **Elicitation** (see `elicitation.md`) |
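
To check whether a family like `db://{table}` fits a resource template, it helps to see how an incoming URI maps back to variables. RFC 6570 defines expansion rather than matching, so SDK matchers may differ in details. This simplified regex matcher is a sketch that handles only `{var}` and `{+var}`; `match_template` is a hypothetical name.

```python
import re
from typing import Optional
from urllib.parse import unquote


def match_template(template: str, uri: str) -> Optional[dict]:
    """Hypothetical matcher: return the template variables, or None on no match."""
    # With one capture group, split() alternates literal text and variable names.
    parts = re.split(r"\{(\+?\w+)\}", template)
    pattern = ""
    for index, part in enumerate(parts):
        if index % 2 == 0:
            pattern += re.escape(part)          # literal text
        elif part.startswith("+"):
            pattern += f"(?P<{part[1:]}>.+)"    # {+var} may contain slashes
        else:
            pattern += f"(?P<{part}>[^/]+)"     # {var} covers one segment
    match = re.fullmatch(pattern, uri)
    if match is None:
        return None
    return {name: unquote(value) for name, value in match.groupdict().items()}


print(match_template("db://{table}", "db://users"))     # {'table': 'users'}
print(match_template("db://{table}", "db://users/42"))  # None
```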
