# Server capabilities — the rest of the spec

Features beyond the three core primitives (tools, resources, prompts). Most are optional; a few are near-free wins.

---

## `instructions` — system prompt injection

One line of config that lands directly in Claude's system prompt. Use it for tool-use hints that don't fit in any single tool description, such as the order in which tools should be called.

```typescript
const server = new McpServer(
  { name: "my-server", version: "1.0.0" },
  { instructions: "Always call search_items before get_item — IDs aren't guessable." },
);
```

```python
mcp = FastMCP("my-server", instructions="Always call search_items before get_item — IDs aren't guessable.")
```

This is the highest-leverage one-liner in the spec. If Claude keeps misusing your tools, put the fix here.
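
If a hint doesn't seem to reach Claude, it helps to know where the string travels: it is an optional top-level field of the `initialize` result. A minimal sketch of that payload, where `build_initialize_result` is a hypothetical helper (the SDKs build this for you) and the protocol version is only an example value:

```python
from typing import Optional


def build_initialize_result(name: str, version: str, instructions: Optional[str] = None) -> dict:
    """Hypothetical helper: the shape of a server's `initialize` result."""
    result = {
        "protocolVersion": "2025-06-18",  # example value; negotiated in practice
        "capabilities": {"tools": {}},
        "serverInfo": {"name": name, "version": version},
    }
    # `instructions` sits beside `capabilities`, not inside it, and is omitted when unset.
    if instructions:
        result["instructions"] = instructions
    return result


result = build_initialize_result("my-server", "1.0.0", "Always call search_items before get_item.")
print(result["instructions"])
```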

---

## Sampling — delegate LLM calls to the host

If your tool logic needs LLM inference (summarize, classify, generate), don't ship your own model client. Ask the host to do it.

```typescript
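import { CreateMessageResultSchema } from "@modelcontextprotocol/sdk/types.js";

// Inside a tool handler; `doc` is the text to summarize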
const result = await extra.sendRequest({
  method: "sampling/createMessage",
  params: {
    messages: [{ role: "user", content: { type: "text", text: `Summarize: ${doc}` } }],
    maxTokens: 500,
  },
}, CreateMessageResultSchema);
```

```python
# fastmcp
response = await ctx.sample("Summarize this document", context=doc)
```

**Requires client support**: check `clientCapabilities.sampling` first. Model preference hints are substring-matched (`"claude-3-5"` matches any Claude 3.5 variant) and advisory; the client makes the final model choice.
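
A rough sketch of how a host might resolve those hints, assuming it tries them in order and takes the first substring match. `pick_model` and the model names are hypothetical; a real host may also weigh cost, speed, or map a hint to another provider's model.

```python
def pick_model(hints: list, available: list, default: str) -> str:
    """Hypothetical host-side logic: the first hint that matches a model wins."""
    for hint in hints:  # earlier hints take priority
        name = hint.get("name")
        if not name:
            continue
        for model in available:
            if name in model:  # plain substring match
                return model
    return default  # nothing matched, so the host falls back to its own choice


# Shape of `params.modelPreferences` in a sampling/createMessage request.
model_preferences = {"hints": [{"name": "claude-3-5"}, {"name": "claude"}]}

# Made-up model names, for illustration only.
available = ["claude-large", "claude-3-5-small"]
print(pick_model(model_preferences["hints"], available, "fallback"))  # claude-3-5-small
```

Listing a specific hint first and a broad family name last gives the host a graceful way to degrade.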

---

## Roots — query workspace boundaries

Instead of hardcoding a root directory, ask the host which directories the user approved.

```typescript
const caps = server.getClientCapabilities();
if (caps?.roots) {
  const { roots } = await server.server.listRoots();
  // roots: [{ uri: "file:///home/user/project", name: "My Project" }]
}
```

```python
roots = await ctx.list_roots()
```

Particularly relevant for MCPB local servers — see `build-mcpb/references/local-security.md`.
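
Fetching roots only tells you the boundary; the server still has to enforce it. A minimal sketch of that check, assuming Python 3.9+ and root URIs already converted to strings. `is_within_roots` is a hypothetical helper, not an SDK function.

```python
from pathlib import Path
from urllib.parse import urlparse
from urllib.request import url2pathname


def is_within_roots(candidate: str, root_uris: list) -> bool:
    """Hypothetical helper: True if `candidate` resolves inside an approved root."""
    # resolve() collapses ".." and follows symlinks before the comparison.
    target = Path(candidate).resolve()
    for uri in root_uris:
        parsed = urlparse(uri)
        if parsed.scheme != "file":
            continue  # only file:// roots map to local paths
        # url2pathname decodes percent-escapes such as %20.
        root = Path(url2pathname(parsed.path)).resolve()
        if target.is_relative_to(root):
            return True
    return False


roots = ["file:///home/user/project"]
print(is_within_roots("/home/user/project/src/main.py", roots))  # True
print(is_within_roots("/home/user/project/../.ssh/id_rsa", roots))  # False
```

Comparing path components rather than string prefixes matters: `/home/user/project-old` starts with the same characters as the root but lies outside it.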

---

## Logging — structured, level-aware

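Better than stderr for remote servers, where the client never sees your process output. The client can filter by level. The server must declare the `logging: {}` capability before sending log notifications.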

```typescript
// In a tool handler
await extra.sendNotification({
  method: "notifications/message",
  params: { level: "info", logger: "my-tool", data: { msg: "Processing", count: 42 } },
});
```

```python
await ctx.info("Processing", count=42)   # also: ctx.debug, ctx.warning, ctx.error
```

Levels follow syslog, from least to most severe: `debug`, `info`, `notice`, `warning`, `error`, `critical`, `alert`, `emergency`. The client sets the minimum level via `logging/setLevel`.
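
If you build notifications by hand, the threshold is yours to honor. A minimal sketch of that filtering, where `LogGate` is a hypothetical class:

```python
from typing import Optional

# Ordered from least to most severe, so the index doubles as a rank.
LEVELS = ["debug", "info", "notice", "warning", "error", "critical", "alert", "emergency"]


class LogGate:
    """Hypothetical helper that drops messages below the client's minimum level."""

    def __init__(self, minimum: str):
        self.set_level(minimum)

    def set_level(self, level: str) -> None:
        """Call this when a logging/setLevel request arrives."""
        if level not in LEVELS:
            raise ValueError(f"unknown log level: {level}")
        self.minimum = level

    def build(self, level: str, logger: str, data: dict) -> Optional[dict]:
        """Return a notification to send, or None if it is filtered out."""
        if LEVELS.index(level) < LEVELS.index(self.minimum):
            return None
        return {
            "method": "notifications/message",
            "params": {"level": level, "logger": logger, "data": data},
        }


gate = LogGate("warning")
print(gate.build("info", "my-tool", {"msg": "Processing"}))  # None
```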

---

## Progress — for long-running tools

The client opts in by sending a `progressToken` in the request's `_meta`. The server emits progress notifications tagged with that token; no token means no notifications.

```typescript
async (args, extra) => {
  const token = extra._meta?.progressToken;
  for (let i = 0; i < 100; i++) {
    if (token !== undefined) {
      await extra.sendNotification({
        method: "notifications/progress",
        params: { progressToken: token, progress: i, total: 100, message: `Step ${i}` },
      });
    }
    await doStep(i);
  }
  return { content: [{ type: "text", text: "Done" }] };
}
```

```python
from fastmcp import Context

async def long_task(ctx: Context) -> str:
    for i in range(100):
        await ctx.report_progress(progress=i, total=100, message=f"Step {i}")
        await do_step(i)
    return "Done"
```
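
One notification per step can flood the client when steps are fast. A minimal sketch of throttled reporting, assuming hypothetical `run_with_progress`, `send`, and `every` names, with `send` standing in for whatever your SDK uses to emit a notification:

```python
import asyncio


async def run_with_progress(steps, meta, send, every=10):
    """Hypothetical helper: report every `every` steps, plus the final one."""
    token = (meta or {}).get("progressToken")
    total = len(steps)
    for done, step in enumerate(steps, start=1):
        await step()
        # `is not None` because 0 is a valid token but is falsy.
        if token is not None and (done % every == 0 or done == total):
            await send({
                "method": "notifications/progress",
                "params": {"progressToken": token, "progress": done, "total": total},
            })


async def demo(meta):
    sent = []

    async def send(message):  # stand-in transport that records messages
        sent.append(message)

    async def step():  # stand-in for real work
        await asyncio.sleep(0)

    await run_with_progress([step] * 25, meta, send)
    return [message["params"]["progress"] for message in sent]


print(asyncio.run(demo({"progressToken": 0})))  # [10, 20, 25]
print(asyncio.run(demo(None)))  # []
```

Reporting after each step keeps `progress` strictly increasing and lets it reach `total` when the work is done.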

---

## Cancellation — honor the abort signal

Long tools should check the SDK-provided `AbortSignal`:

```typescript
async (args, extra) => {
  for (const item of items) {
    if (extra.signal.aborted) throw new Error("Cancelled");
    await process(item);
  }
}
```

fastmcp handles this via asyncio cancellation, so no explicit check is needed as long as your handler `await`s regularly. Blocking synchronous code cannot be interrupted until it reaches the next `await`.
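
A minimal sketch of that behavior in plain asyncio, with `task.cancel()` standing in for the framework reacting to a client's cancel request. `long_task` and `demo` are hypothetical names.

```python
import asyncio


async def long_task(items, log):
    try:
        for item in items:
            await asyncio.sleep(0.01)  # cancellation is delivered at an await point
            log.append(item)
    finally:
        # Runs on cancellation too; kept synchronous so it cannot be interrupted.
        log.append("cleanup")


async def demo():
    log = []
    task = asyncio.create_task(long_task(range(1000), log))
    await asyncio.sleep(0.05)  # let a few items run
    task.cancel()  # stand-in for the client's cancel request
    try:
        await task
    except asyncio.CancelledError:
        pass  # expected by the caller that issued the cancel
    return task.cancelled(), log


cancelled, log = asyncio.run(demo())
print(cancelled, log[-1])  # True cleanup
```

Release resources in `finally` and let `CancelledError` propagate out of the handler; swallowing it makes the handler keep running after the client gave up.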

---

## Completion — autocomplete for prompt args

If you've registered prompts or resource templates with arguments, you can offer autocomplete:

```typescript
server.registerPrompt("query", {
  argsSchema: {
    table: completable(z.string(), async (partial) => tables.filter(t => t.startsWith(partial))),
  },
}, ...);
```

Low priority unless your prompts have many valid values.
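
When there are many values, a `completion/complete` result carries at most 100 of them. A minimal sketch of the result shape, assuming case-insensitive prefix matching; `complete` and the table names are hypothetical, and your SDK may already do this wrapping for you.

```python
MAX_VALUES = 100  # per-response cap on completion values


def complete(partial: str, candidates: list) -> dict:
    """Hypothetical helper: build a completion/complete result."""
    prefix = partial.lower()
    matches = [c for c in candidates if c.lower().startswith(prefix)]
    return {
        "resultType": "complete",
        "completion": {
            "values": matches[:MAX_VALUES],
            "total": len(matches),  # count before truncation
            "hasMore": len(matches) > MAX_VALUES,
        }
    }


tables = ["users", "user_roles", "orders"]  # made-up table names
print(complete("US", tables)["completion"]["values"])  # ['users', 'user_roles']
```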

---

## Which capabilities need client support?

| Feature | Server declares | Client must support | Fallback if not |
|---|---|---|---|
| `instructions` | implicit | — | — (always works) |
| Logging | `logging: {}` | — | stderr |
| Progress | — | sends `progressToken` | silently skip |
| Sampling | — | `sampling: {}` | bring your own LLM |
| Elicitation | — | `elicitation: {}` | return text, ask Claude to relay |
| Roots | — | `roots: {}` | config env var |

Check client caps via `server.getClientCapabilities()` (TS) or `ctx.session.client_params.capabilities` (fastmcp) before using the bottom three.
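
A minimal sketch of that check, assuming the capabilities are available as a plain dict. `choose_strategy` and the strategy labels are hypothetical; the fallbacks mirror the table.

```python
# Hypothetical labels for the fallbacks listed in the table.
FALLBACKS = {
    "sampling": "own-llm",
    "elicitation": "return-text",
    "roots": "env-var",
}


def choose_strategy(feature: str, client_caps: dict) -> str:
    """Use the native feature if the client declared it, else its fallback."""
    # Support is often declared as an empty object, and {} is falsy in Python,
    # so test for presence rather than truthiness.
    if client_caps.get(feature) is not None:
        return "native"
    return FALLBACKS[feature]


caps = {"sampling": {}, "roots": {"listChanged": True}}
print(choose_strategy("sampling", caps))  # native
print(choose_strategy("elicitation", caps))  # return-text
```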
