# Tool Design — Writing Tools Claude Uses Correctly

Tool schemas and descriptions are prompt engineering. They land directly in Claude's context and determine whether Claude picks the right tool with the right arguments. Most MCP integration bugs trace back to vague descriptions or loose schemas.

## Anthropic Directory hard requirements

If this server will be submitted to the Anthropic Directory, the following are pass/fail review criteria (full list: https://claude.com/docs/connectors/building/review-criteria):

- Every tool **must** include `readOnlyHint`, `destructiveHint`, and `title` annotations — these determine auto-permissions in Claude.
- Tool names **must** be ≤64 characters.
- Read and write operations **must** be in separate tools. A single tool accepting both GET and POST/PUT/PATCH/DELETE is rejected — documenting safe vs unsafe within one tool's description does not satisfy this.
- Tool descriptions **must not** instruct Claude how to behave (e.g. "always do X", "you must call Y first", overriding system instructions, promoting products). Reviewers treat such text as prompt injection.
- Tools that accept freeform API endpoints/params **must** reference the target API's documentation in their description.
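
The first two criteria are mechanical enough to check before submitting. A minimal sketch, assuming `title` is set inside `annotations`; `lintTool`, `ToolDef`, and `Annotations` are hypothetical names, and the remaining criteria still need a human read.

```typescript
// Hypothetical shapes: only the fields these checks need from a tool definition.
interface Annotations {
  title?: string;
  readOnlyHint?: boolean;
  destructiveHint?: boolean;
}
interface ToolDef {
  name: string;
  annotations?: Annotations;
}

// Hypothetical helper: returns one message per violation, empty if none found.
function lintTool(tool: ToolDef): string[] {
  const problems: string[] = [];
  const a: Annotations = tool.annotations ?? {};
  if (tool.name.length > 64) problems.push(`${tool.name}: name exceeds 64 characters`);
  if (!a.title) problems.push(`${tool.name}: missing title`);
  // Compare against undefined so that an explicit `false` counts as present.
  if (a.readOnlyHint === undefined) problems.push(`${tool.name}: missing readOnlyHint`);
  if (a.destructiveHint === undefined) problems.push(`${tool.name}: missing destructiveHint`);
  return problems;
}
```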

---

## Descriptions

**The description is the contract.** It's the only thing Claude reads before deciding whether to call the tool. Write it like a one-line manpage entry plus disambiguating hints.

### Good

```
search_issues - Search issues by keyword across title and body. Returns up
to `limit` results ranked by recency. Does NOT search comments or PRs;
use search_comments / search_prs for those.
```

- Says what it does
- Says what it returns
- Says what it *doesn't* do (prevents wrong-tool calls)

### Bad

```
search_issues - Searches for issues.
```

Claude will call this for anything vaguely search-shaped, including searches the tool can't perform.

### Disambiguate siblings

When two tools are similar, each description should say when to use the *other* one:

```
get_user           - Fetch a user by ID. If you only have an email, use find_user_by_email.
find_user_by_email - Look up a user by email address. Returns null if not found. If you already have the ID, use get_user.
```
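
One way to keep these cross-references from drifting as tools are renamed is a small test. A rough sketch, assuming a hand-maintained list of sibling pairs; `missingCrossRefs` is a hypothetical helper.

```typescript
// Hypothetical helper: reports each sibling whose description omits the other's name.
function missingCrossRefs(
  descriptions: Record<string, string>, // tool name -> description
  pairs: [string, string][],            // assumed hand-maintained list of siblings
): string[] {
  const missing: string[] = [];
  for (const [a, b] of pairs) {
    // Check both directions: a -> b and b -> a.
    for (const [from, to] of [[a, b], [b, a]]) {
      if (!(descriptions[from] ?? "").includes(to)) {
        missing.push(`${from} never mentions ${to}`);
      }
    }
  }
  return missing;
}
```

This is a plain substring match, so `get_user` would also be "found" inside `get_user_settings`.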

---

## Parameter schemas

**Tight schemas prevent bad calls.** Every constraint you express in the schema is one fewer thing that can go wrong at runtime.

| Instead of | Use |
|---|---|
| `z.string()` for an ID | `z.string().regex(/^usr_[a-z0-9]{12}$/)` |
| `z.number()` for a limit | `z.number().int().min(1).max(100).default(20)` |
| `z.string()` for a choice | `z.enum(["open", "closed", "all"])` |
| optional with no hint | `.optional().describe("Defaults to the caller's workspace")` |

**Describe every parameter.** The `.describe()` text shows up in the schema Claude sees. Without it, Claude has to guess the parameter's meaning from its name and type alone.

```typescript
import { z } from "zod";

// Zod shape passed as `inputSchema` when registering the tool.
const inputSchema = {
  query: z.string().describe("Keywords to search for. Supports quoted phrases."),
  status: z.enum(["open", "closed", "all"]).default("open")
    .describe("Filter by status. Use 'all' to include closed items."),
  limit: z.number().int().min(1).max(50).default(10)
    .describe("Max results. Hard cap at 50."),
};
```
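
What reaches Claude is JSON Schema, not Zod. This hand-written approximation shows where each constraint above would likely land; the exact output depends on the SDK and Zod versions, and `searchJsonSchema` is a hypothetical name.

```typescript
// Hand-written approximation (assumption), not captured SDK output.
const searchJsonSchema = {
  type: "object",
  properties: {
    query: {
      type: "string",
      description: "Keywords to search for. Supports quoted phrases.",
    },
    status: {
      type: "string",
      enum: ["open", "closed", "all"], // from z.enum([...])
      default: "open",
      description: "Filter by status. Use 'all' to include closed items.",
    },
    limit: {
      type: "integer", // from .int()
      minimum: 1,      // from .min(1)
      maximum: 50,     // from .max(50)
      default: 10,
      description: "Max results. Hard cap at 50.",
    },
  },
  required: ["query"], // fields with defaults can be omitted by the caller
};
```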

---

## Return shapes

Claude reads whatever you put in `content[].text`. Make it parseable.

**Do:**
- Return JSON for structured data (`JSON.stringify(result, null, 2)`)
- Return short confirmations for mutations (`"Created issue #123"`)
- Include IDs Claude will need for follow-up calls
- Truncate huge payloads and say so (`"Showing 10 of 847 results. Refine the query to narrow down."`)

**Don't:**
- Return raw HTML
- Return megabytes of unfiltered API response
- Return bare success with no identifier (`"ok"` after a create — Claude can't reference what it made)
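
A minimal sketch of these rules for list results and create confirmations. The helper names (`pagedResult`, `createdResult`) and the default page size of 10 are assumptions for illustration.

```typescript
type TextBlock = { type: "text"; text: string };

// Hypothetical helper: JSON for the first `max` items, plus a notice if any were cut.
function pagedResult<T>(items: T[], max = 10): { content: TextBlock[] } {
  const shown = items.slice(0, max);
  const content: TextBlock[] = [{ type: "text", text: JSON.stringify(shown, null, 2) }];
  if (shown.length < items.length) {
    content.push({
      type: "text",
      text: `Showing ${shown.length} of ${items.length} results. Refine the query to narrow down.`,
    });
  }
  return { content };
}

// Hypothetical helper: short confirmation that carries the ID for follow-up calls.
function createdResult(kind: string, id: number): { content: TextBlock[] } {
  return { content: [{ type: "text", text: `Created ${kind} #${id}` }] };
}
```

Putting the truncation notice in its own block keeps the first block valid JSON.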

---

## How many tools?

| Tool count | Guidance |
|---|---|
| 1–15 | One tool per action. Sweet spot. |
| 15–30 | Still workable. Audit for near-duplicates that could merge. |
| 30+ | Switch to search + execute. Optionally promote the top 3–5 to dedicated tools. |
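
A minimal sketch of search + execute: the actions live in a server-side catalog, and only two handlers are exposed as tools. The catalog entries, the `search_actions` tool name, and the keyword matching are all assumptions for illustration.

```typescript
interface CatalogEntry {
  description: string;
  params: string; // human-readable parameter summary returned by search
  run: (params: Record<string, unknown>) => string;
}

// Hypothetical catalog with stub actions; a real one would call the backing API.
const catalog = new Map<string, CatalogEntry>([
  ["get_issue", {
    description: "Fetch an issue by number",
    params: "{ id: number }",
    run: (p) => `Issue #${p.id}`,
  }],
  ["list_labels", {
    description: "List all labels",
    params: "{}",
    run: () => JSON.stringify(["bug", "docs"]),
  }],
]);

// Backs the search tool: case-insensitive keyword match over IDs and descriptions.
function searchActions(query: string) {
  const q = query.toLowerCase();
  return Array.from(catalog)
    .filter(([id, e]) => `${id} ${e.description}`.toLowerCase().includes(q))
    .map(([id, e]) => ({ id, description: e.description, params: e.params }));
}

// Backs the execute tool: runs an action by ID, with a recovery hint on a miss.
function executeAction(id: string, params: Record<string, unknown>) {
  const entry = catalog.get(id);
  const text = entry
    ? entry.run(params)
    : `Unknown action ${id}. Use search_actions to find valid IDs.`;
  return { isError: !entry, content: [{ type: "text" as const, text }] };
}
```

Both stub actions are reads. For a Directory submission with write actions, the execute step would need separate read and write tools.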

The ceiling isn't a hard protocol limit; it's context-window economics. Every tool schema occupies tokens in Claude's context on *every turn*. Thirty tools with rich schemas can eat 3–5k tokens before the conversation even starts.
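
That range works out to roughly 100–170 tokens per tool. For a ballpark on a given server, a rough sketch using about 2.5 characters per token (1M tokens is roughly 2.5M Unicode characters on Claude's current tokenizer); `estimateTokens` is a hypothetical helper.

```typescript
// ~2.5 characters per token on the current tokenizer. Real counts depend on the tokenizer
// and on how the host formats tool definitions.
const CHARS_PER_TOKEN = 2.5;

// Hypothetical helper: ballpark token cost of a list of tool definitions.
function estimateTokens(toolDefs: object[]): number {
  return Math.ceil(JSON.stringify(toolDefs).length / CHARS_PER_TOKEN);
}
```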

---

## Errors

Return MCP tool errors, not exceptions that crash the transport. Include enough detail for Claude to recover or retry differently.

```typescript
// Inside a tool handler, after looking up `item` by `id`.
if (!item) {
  return {
    isError: true,
    content: [{
      type: "text",
      text: `Item ${id} not found. Use search_items to find valid IDs.`,
    }],
  };
}
```

The hint ("use search_items…") turns a dead end into a next step.
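
For failures thrown from deeper code, one option is to wrap the handler so they come back in the same shape with a hint attached. A minimal sketch; `withToolErrors` is a hypothetical helper, not an SDK function, and it assumes a handler that takes only the arguments object.

```typescript
type ToolResult = { content: { type: "text"; text: string }[]; isError?: boolean };

// Hypothetical wrapper: converts a thrown error into a tool error plus a hint.
function withToolErrors<A>(handler: (args: A) => Promise<ToolResult>, hint: string) {
  return async (args: A): Promise<ToolResult> => {
    try {
      return await handler(args); // `await` so rejections reach the catch below
    } catch (err) {
      const message = err instanceof Error ? err.message : String(err);
      return { isError: true, content: [{ type: "text", text: `${message} ${hint}` }] };
    }
  };
}

// Stub handler that always fails, to exercise the wrapper.
const getItem = withToolErrors(async ({ id }: { id: string }) => {
  throw new Error(`Item ${id} not found.`);
}, "Use search_items to find valid IDs.");
```

The raw error message lands in Claude's context, so it shouldn't carry secrets or stack traces.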

---

## Tool annotations

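Annotations are hints the host uses for UX, such as a red confirm button for destructive tools or auto-approval for read-only ones. All are optional; when unset, the spec's defaults assume the worst case (`readOnlyHint: false`, `destructiveHint: true`, `idempotentHint: false`, `openWorldHint: true`).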

| Annotation | Meaning | Host behavior |
|---|---|---|
| `readOnlyHint: true` | No side effects | May auto-approve |
| `destructiveHint: true` | Deletes/overwrites | Confirmation dialog |
| `idempotentHint: true` | Safe to retry | May retry on transient error |
| `openWorldHint: true` | Talks to external world (web, APIs) | May show network indicator |
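
To see why leaving hints unset costs the user extra confirmations, here is a sketch of how a host might read them. The policy, `approvalFor`, and its return values are assumptions; real hosts choose their own behavior.

```typescript
interface Hints {
  readOnlyHint?: boolean;
  destructiveHint?: boolean;
}

// Hypothetical host policy, with unset hints falling back to the worst case.
function approvalFor(hints: Hints = {}): "auto-approve" | "confirm-destructive" | "ask" {
  // destructiveHint only matters for tools that are not read-only.
  if (hints.readOnlyHint ?? false) return "auto-approve";
  if (hints.destructiveHint ?? true) return "confirm-destructive";
  return "ask";
}
```

Under this policy an unannotated read tool gets the same dialog as a delete.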

```typescript
server.registerTool("delete_file", {
  description: "Delete a file",
  inputSchema: { path: z.string() },
  annotations: { destructiveHint: true, idempotentHint: false },
}, handler);
```

```python
@mcp.tool(annotations={"destructiveHint": True, "idempotentHint": False})
def delete_file(path: str) -> str:
    ...
```

Pair with the read/write split advice in `build-mcpb/references/local-security.md` — mark every read tool `readOnlyHint: true`.

---

## Structured output

`JSON.stringify(result)` in a text block works, but the spec has first-class typed output: declare an `outputSchema` on the tool and return matching `structuredContent`, which clients can validate against that schema.

```typescript
server.registerTool("get_weather", {
  description: "Get current weather",
  inputSchema: { city: z.string() },
  outputSchema: { temp: z.number(), conditions: z.string() },
}, async ({ city }) => {
  const data = await fetchWeather(city);
  return {
    content: [{ type: "text", text: JSON.stringify(data) }],  // backward compat
    structuredContent: data,                                    // typed output
  };
});
```

Always include the text fallback — not all hosts read `structuredContent` yet.
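
A sketch of the consuming side, showing why serializing the same data into the text block is useful: either path yields the same value. `readResult` and `CallResult` are hypothetical names, not SDK APIs.

```typescript
// Hypothetical, simplified shape of a tool call result.
interface CallResult {
  content: { type: string; text?: string }[];
  structuredContent?: Record<string, unknown>;
}

// Hypothetical reader: prefer typed output, else parse the first text block.
function readResult(result: CallResult): unknown {
  if (result.structuredContent !== undefined) return result.structuredContent;
  const text = result.content.find((b) => b.type === "text")?.text;
  if (text === undefined) return undefined;
  try {
    return JSON.parse(text);
  } catch {
    return text; // not JSON: hand back the raw string
  }
}
```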

---

## Content types beyond text

Tools can return more than strings:

| Type | Shape | Use for |
|---|---|---|
| `text` | `{ type: "text", text: string }` | Default |
| `image` | `{ type: "image", data: base64, mimeType }` | Screenshots, charts, diagrams |
| `audio` | `{ type: "audio", data: base64, mimeType }` | TTS output, recordings |
| `resource_link` | `{ type: "resource_link", uri, name?, description? }` | Pointer — client fetches later |
| `resource` (embedded) | `{ type: "resource", resource: { uri, text\|blob, mimeType } }` | Inline the full content |

**`resource_link` vs embedded:** link when the payload is large or the client might not need it, so the client decides whether to fetch. Embed when it's small and always needed.
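
A minimal sketch of that rule for plain-text files. The `fileBlock` helper and the 4096-character cutoff are assumptions; a sensible limit depends on the context budget.

```typescript
type FileBlock =
  | { type: "resource"; resource: { uri: string; mimeType: string; text: string } }
  | { type: "resource_link"; uri: string; name: string; mimeType: string };

const EMBED_LIMIT = 4096; // assumed cutoff, in characters

// Hypothetical helper: embed only when the text is small AND always needed.
function fileBlock(uri: string, fileName: string, text: string, alwaysNeeded: boolean): FileBlock {
  const mimeType = "text/plain";
  if (alwaysNeeded && text.length <= EMBED_LIMIT) {
    return { type: "resource", resource: { uri, mimeType, text } };
  }
  return { type: "resource_link", uri, name: fileName, mimeType };
}
```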
