# Version pins

This file collects every version-sensitive claim in this skill, including those stated in the `build-mcp-app` and `build-mcpb` directories. Check these claims first when updating the skill.

| Claim | Where stated | Last verified |
|---|---|---|
| `@modelcontextprotocol/ext-apps@1.2.2` CDN pin | `build-mcp-app/SKILL.md`, `build-mcp-app/references/widget-templates.md` (4×) | 2026-03 |
| Claude Code ≥2.1.76 for elicitation | `elicitation.md:15`, `build-mcp-server/SKILL.md:43,76` | 2026-03 |
| MCP spec 2025-11-25 status of CIMD (Client ID Metadata Documents) and DCR (Dynamic Client Registration) | `auth.md:20,24,41` | 2026-03 |
| MCPB manifest schema v0.4 | `build-mcpb/references/manifest-schema.md` | 2026-03 |
| Cloudflare `agents` SDK / `McpAgent` API | `deploy-cloudflare-workers.md` | 2026-03 |
| Cloudflare template path `cloudflare/ai/demos/remote-mcp-authless` | `deploy-cloudflare-workers.md` | 2026-03 |
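
Line references such as `auth.md:20,24,41` drift whenever the target file is edited. A minimal sketch for printing the referenced lines so you can confirm they still hold the claim; `show_ref` is a hypothetical helper, and it assumes the path resolves from your current directory.

```bash
# Hypothetical helper: print each line named by a "file:N[,N...]" reference.
# Assumption: the file path resolves from the current directory.
show_ref() {
  local file lines n
  file=${1%:*}     # everything before the last colon
  lines=${1##*:}   # comma-separated line numbers after the last colon
  for n in $(printf '%s' "$lines" | tr ',' ' '); do
    # sed prints only line n; the text is empty if the file is shorter than n lines
    printf '%s:%s: %s\n' "$file" "$n" "$(sed -n "${n}p" "$file")"
  done
}

# Usage, from the directory that contains auth.md:
#   show_ref auth.md:20,24,41
```

If a printed line is empty or unrelated to the claim, update the line numbers in the table.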

## How to verify

```bash
# Latest published ext-apps version (compare against the CDN pin)
npm view @modelcontextprotocol/ext-apps version

# Cloudflare template still exists (prints a blob SHA; a 404 means it moved or was removed)
gh api repos/cloudflare/ai/contents/demos/remote-mcp-authless/src/index.ts --jq '.sha'

# MCPB v0.4 schema URL still resolves (expect a 200 status line)
curl -sI https://raw.githubusercontent.com/anthropics/mcpb/main/schemas/mcpb-manifest-v0.4.schema.json | head -1
```
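
`npm view` only prints a version; you still have to compare it with the pin. A minimal sketch of that comparison, assuming plain dotted versions and a `sort` that supports `-V` (GNU coreutils does); `version_ge` and `check_pin` are hypothetical helpers, not part of any tool above.

```bash
# Hypothetical helper: succeed if version $1 >= version $2.
# Assumption: `sort -V` is available and versions are plain dotted numbers.
version_ge() {
  # $2 sorts first (or ties) exactly when $1 >= $2
  [ "$(printf '%s\n%s\n' "$1" "$2" | sort -V | head -n 1)" = "$2" ]
}

# Hypothetical helper: report how a pinned version relates to the latest one.
check_pin() {
  local name pinned latest
  name=$1
  pinned=$2
  latest=$3
  if [ -z "$latest" ]; then
    echo "unknown: $name (lookup returned nothing)"
  elif [ "$pinned" = "$latest" ]; then
    echo "ok: $name $pinned"
  elif version_ge "$latest" "$pinned"; then
    echo "stale: $name $pinned < $latest"
  else
    echo "ahead: $name $pinned > $latest"
  fi
}

# Usage (needs network access):
#   check_pin ext-apps 1.2.2 "$(npm view @modelcontextprotocol/ext-apps version)"
```

`sort -V` compares numeric fields as numbers, so `2.1.100` correctly clears a floor of `2.1.76`, which a plain string comparison gets wrong. It does not follow semver prerelease ordering, so check tags like `-beta` by hand.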
