---
name: build-mcpb
description: This skill should be used when the user wants to "package an MCP server", "bundle an MCP", "make an MCPB", "ship a local MCP server", "distribute a local MCP", discusses ".mcpb files", mentions bundling a Node or Python runtime with their MCP server, or needs an MCP server that interacts with the local filesystem, desktop apps, or OS and must be installable without the user having Node/Python set up.
version: 0.1.0
---

# Build an MCPB (Bundled Local MCP Server)

MCPB is a local MCP server **packaged with its runtime**. The user installs one file; it runs without needing Node, Python, or any toolchain on their machine. It's the sanctioned way to distribute local MCP servers.

> MCPB is the **secondary** distribution path. Anthropic recommends remote MCP servers for directory listing — see https://claude.com/docs/connectors/building/what-to-build.

**Use MCPB when the server must run on the user's machine** — reading local files, driving a desktop app, talking to localhost services, OS-level APIs. If your server only hits cloud APIs, you almost certainly want a remote HTTP server instead (see `build-mcp-server`). Don't pay the MCPB packaging tax for something that could be a URL.

---

## What an MCPB bundle contains

```
my-server.mcpb              (zip archive)
├── manifest.json           ← identity, entry point, config schema, compatibility
├── server/                 ← your MCP server code
│   ├── index.js
│   └── node_modules/       ← bundled dependencies (or vendored)
└── icon.png
```

The host reads `manifest.json`, launches `server.mcp_config.command` as a **stdio** MCP server, and exchanges JSON-RPC messages with it over stdin/stdout. From your code's perspective it's identical to any local stdio server; only the packaging differs.
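
A minimal sketch of that launch-and-pipe step, using the stdio transport's newline-delimited JSON framing. `exchange` and `McpConfig` are hypothetical names. A real host keeps the process alive; this one-shot version only illustrates the wiring.

```typescript
import { spawnSync } from "node:child_process";

// Hypothetical type: `server.mcp_config` after variables have been substituted.
interface McpConfig {
  command: string;
  args?: string[];
  env?: Record<string, string>;
}

// Hypothetical helper: spawn the server, write one JSON message per line to
// its stdin, close stdin, and parse each non-empty stdout line as JSON.
function exchange(cfg: McpConfig, messages: object[]): unknown[] {
  const result = spawnSync(cfg.command, cfg.args ?? [], {
    env: cfg.env,
    input: messages.map(m => JSON.stringify(m) + "\n").join(""),
    encoding: "utf8",
    timeout: 10_000,
  });
  if (result.error) throw result.error;
  return result.stdout
    .split("\n")
    .filter(line => line.trim() !== "")
    .map(line => JSON.parse(line));
}
```

Because every stdout line is parsed as a message, a stray `console.log` in the server corrupts the stream. Send diagnostics to stderr with `console.error`.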

---

## Manifest

```json
{
  "$schema": "https://raw.githubusercontent.com/anthropics/mcpb/main/schemas/mcpb-manifest-v0.4.schema.json",
  "manifest_version": "0.4",
  "name": "local-files",
  "version": "0.1.0",
  "description": "Read, search, and watch files on the local filesystem.",
  "author": { "name": "Your Name" },
  "server": {
    "type": "node",
    "entry_point": "server/index.js",
    "mcp_config": {
      "command": "node",
      "args": ["${__dirname}/server/index.js"],
      "env": {
        "ROOT_DIR": "${user_config.rootDir}"
      }
    }
  },
  "user_config": {
    "rootDir": {
      "type": "directory",
      "title": "Root directory",
      "description": "Directory to expose. Defaults to ~/Documents.",
      "default": "${HOME}/Documents",
      "required": true
    }
  },
  "compatibility": {
    "claude_desktop": ">=1.0.0",
    "platforms": ["darwin", "win32", "linux"]
  }
}
```

**`server.type`**: `node`, `python`, or `binary`. Informational only; the host launches whatever `mcp_config` specifies.

**`server.mcp_config`**: the literal command/args/env to spawn. Use `${__dirname}` for bundle-relative paths and `${user_config.<key>}` to substitute install-time config. **There's no auto-prefix**: your server sees exactly the env var names you put in `env`.
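
The substitution can be modeled roughly as follows. This is a sketch of the behavior described here, not the host's code: `expand` and `expandEnv` are hypothetical, and only the two variables above are handled.

```typescript
// Hypothetical model of manifest variable substitution.
function expand(template: string, bundleDir: string, userConfig: Record<string, string>): string {
  const prefix = "user_config.";
  return template.replace(/\$\{([^}]+)\}/g, (match: string, name: string) => {
    if (name === "__dirname") return bundleDir;
    if (name.startsWith(prefix)) return userConfig[name.slice(prefix.length)] ?? match;
    return match; // this sketch handles only the two variables above
  });
}

// Values are expanded; keys pass through unchanged (no auto-prefix).
function expandEnv(
  env: Record<string, string>,
  bundleDir: string,
  userConfig: Record<string, string>,
): Record<string, string> {
  const out: Record<string, string> = {};
  for (const key of Object.keys(env)) {
    out[key] = expand(env[key], bundleDir, userConfig);
  }
  return out;
}

// Hypothetical install location and user choice.
const resolvedEnv = expandEnv(
  { ROOT_DIR: "${user_config.rootDir}" },
  "/ext/local-files",
  { rootDir: "/home/me/notes" },
);
// resolvedEnv is { ROOT_DIR: "/home/me/notes" }
```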

**`user_config`**: install-time settings surfaced in the host's UI. `type: "directory"` renders a native folder picker. `sensitive: true` stores the value in the OS keychain. See `references/manifest-schema.md` for all fields.
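
As a sketch, a secret could be declared and handed to the server like this. It is a partial manifest to merge into the full one, and `apiToken` and `API_TOKEN` are hypothetical names.

```json
{
  "server": {
    "mcp_config": {
      "env": { "API_TOKEN": "${user_config.apiToken}" }
    }
  },
  "user_config": {
    "apiToken": {
      "type": "string",
      "title": "API token",
      "description": "Hypothetical example: token for a localhost service.",
      "sensitive": true,
      "required": true
    }
  }
}
```

The server would then read `process.env.API_TOKEN`; the secret never appears in the bundle itself.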

---

## Server code: same as local stdio

The server itself is a standard stdio MCP server. Nothing MCPB-specific in the tool logic.

```typescript
import { McpServer } from "@modelcontextprotocol/sdk/server/mcp.js";
import { StdioServerTransport } from "@modelcontextprotocol/sdk/server/stdio.js";
import { z } from "zod";
import { readFile, readdir } from "node:fs/promises";
import { join } from "node:path";
import { homedir } from "node:os";

// ROOT_DIR comes from what you put in manifest's server.mcp_config.env — no auto-prefix
const ROOT = (process.env.ROOT_DIR ?? join(homedir(), "Documents"));

const server = new McpServer({ name: "local-files", version: "0.1.0" });

server.registerTool(
  "list_files",
  {
    description: "List files in a directory under the configured root.",
    inputSchema: { path: z.string().default(".") },
    annotations: { readOnlyHint: true },
  },
  async ({ path }) => {
    const entries = await readdir(join(ROOT, path), { withFileTypes: true });
    const list = entries.map(e => ({ name: e.name, dir: e.isDirectory() }));
    return { content: [{ type: "text", text: JSON.stringify(list, null, 2) }] };
  },
);

server.registerTool(
  "read_file",
  {
    description: "Read a file's contents. Path is relative to the configured root.",
    inputSchema: { path: z.string() },
    annotations: { readOnlyHint: true },
  },
  async ({ path }) => {
    const text = await readFile(join(ROOT, path), "utf8");
    return { content: [{ type: "text", text }] };
  },
);

const transport = new StdioServerTransport();
await server.connect(transport);
```

**Sandboxing is entirely your job.** There is no manifest-level sandbox — the process runs with full user privileges. Validate paths, refuse to escape `ROOT`, allowlist spawns. See `references/local-security.md`.
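
A purely lexical `..` check misses a symlink inside the root that points outside it. One possible symlink-aware check is sketched here; `confine` is a hypothetical name, and it assumes the target already exists (as it does for read-only tools), since `realpathSync` throws otherwise.

```typescript
import { realpathSync } from "node:fs";
import { isAbsolute, relative, resolve, sep } from "node:path";

// Hypothetical helper: return the real path of `userPath` if it lies inside `root`.
// Assumption: the target exists; realpathSync throws ENOENT if it does not.
function confine(root: string, userPath: string): string {
  const realRoot = realpathSync(root);
  // Follow symlinks first, then compare, so links cannot smuggle a path out.
  const target = realpathSync(resolve(realRoot, userPath));
  const rel = relative(realRoot, target);
  // isAbsolute(rel) catches a different drive letter on Windows.
  if (rel === ".." || rel.startsWith(".." + sep) || isAbsolute(rel)) {
    throw new Error(`Path escapes root: ${userPath}`);
  }
  return target;
}
```

Comparing via `relative` avoids the classic `startsWith(root)` bug, where `/data-private` passes a check for `/data`.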

Before deriving `ROOT` from a config env var, check whether the host supports `roots/list`, the spec-native way to get user-approved directories. See `references/local-security.md` for the pattern.
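
A minimal sketch of "prefer roots, fall back to config". `RootsSource` and `allowedDirs` are hypothetical names; the interface stands for the two calls that `references/local-security.md` uses, `server.getClientCapabilities()` and `server.server.listRoots()`.

```typescript
import { fileURLToPath } from "node:url";

// Hypothetical interface for server.getClientCapabilities() and server.server.listRoots().
interface RootsSource {
  getClientCapabilities(): { roots?: object } | undefined;
  listRoots(): Promise<{ roots: { uri: string }[] }>;
}

// Hypothetical helper: use host-approved roots when available, else the configured dir.
async function allowedDirs(source: RootsSource, fallback: string): Promise<string[]> {
  if (!source.getClientCapabilities()?.roots) return [fallback];
  const { roots } = await source.listRoots();
  const dirs = roots
    .filter(r => r.uri.startsWith("file://")) // only local paths are usable here
    .map(r => fileURLToPath(r.uri));
  return dirs.length > 0 ? dirs : [fallback];
}
```

Client capabilities are only known after the `initialize` handshake, so call this from inside a tool handler rather than at module load.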

---

## Build pipeline

### Node

```bash
npm install
npx esbuild src/index.ts --bundle --platform=node --outfile=server/index.js
# or: copy node_modules wholesale into server/ if native deps resist bundling
npx @anthropic-ai/mcpb pack
```

`mcpb pack` validates `manifest.json` against the schema, then zips the directory into a `.mcpb` file.
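
A schema describes the manifest's shape, so it may be worth confirming separately that the files it points to were actually built. A small pre-pack sketch, assuming bundle paths in `args` are written as `${__dirname}/...`; `referencedPaths` and `missingFiles` are hypothetical helpers, not part of the `mcpb` CLI.

```typescript
import { existsSync, readFileSync } from "node:fs";
import { join } from "node:path";

// Only the manifest fields this check reads.
interface ServerBlock {
  entry_point: string;
  mcp_config: { args?: string[] };
}

// Hypothetical helper: bundle-relative paths named by entry_point and args, deduplicated.
function referencedPaths(server: ServerBlock): string[] {
  const prefix = "${__dirname}/"; // assumption: bundle paths use this prefix
  const fromArgs = (server.mcp_config.args ?? [])
    .filter(arg => arg.startsWith(prefix))
    .map(arg => arg.slice(prefix.length));
  return Array.from(new Set([server.entry_point, ...fromArgs]));
}

// Hypothetical helper: referenced paths that do not exist under bundleDir.
function missingFiles(bundleDir: string): string[] {
  const manifest = JSON.parse(readFileSync(join(bundleDir, "manifest.json"), "utf8"));
  return referencedPaths(manifest.server).filter(p => !existsSync(join(bundleDir, p)));
}
```

Run `missingFiles(".")` between the build and `mcpb pack`, and fail the build if it returns anything.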

### Python

```bash
pip install -t server/vendor -r requirements.txt
npx @anthropic-ai/mcpb pack
```

Vendor dependencies into a subdirectory (`server/vendor` above) and prepend that directory to `sys.path` in your entry script. Native extensions (numpy, etc.) must be built separately for each target platform, so avoid native deps if you can.
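
An alternative to editing `sys.path` in code is setting `PYTHONPATH` from the manifest, which Python adds to `sys.path` at startup. A sketch of the `server` block: `server/main.py` is a hypothetical entry script, and the interpreter name (`python` vs `python3`) is an assumption that varies by platform.

```json
{
  "server": {
    "type": "python",
    "entry_point": "server/main.py",
    "mcp_config": {
      "command": "python",
      "args": ["${__dirname}/server/main.py"],
      "env": { "PYTHONPATH": "${__dirname}/server/vendor" }
    }
  }
}
```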

---

## MCPB has no sandbox — security is on you

Unlike mobile app stores, MCPB does NOT enforce permissions. The manifest has no `permissions` block — the server runs with full user privileges. `references/local-security.md` is mandatory reading, not optional. Every path must be validated, every spawn must be allowlisted, because nothing stops you at the platform level.
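
One way to allowlist spawns, sketched under the assumption that your tools need only a fixed set of commands: the caller picks an action name, never a command line. `ALLOWED_COMMANDS`, `runAllowed`, and both entries are hypothetical.

```typescript
import { execFileSync } from "node:child_process";

// Hypothetical allowlist: action name -> fixed executable and fixed arguments.
const ALLOWED_COMMANDS = new Map<string, { file: string; args: string[] }>([
  ["runtime-version", { file: process.execPath, args: ["--version"] }],
  ["git-status", { file: "git", args: ["status", "--short"] }],
]);

// Hypothetical helper: run an allowlisted action and return its stdout.
function runAllowed(action: string, cwd: string): string {
  const entry = ALLOWED_COMMANDS.get(action);
  if (!entry) throw new Error(`Command not allowed: ${action}`);
  // execFileSync does not invoke a shell, so nothing is interpreted as shell syntax.
  return execFileSync(entry.file, entry.args, {
    cwd,
    encoding: "utf8",
    timeout: 10_000,
    stdio: ["ignore", "pipe", "pipe"], // keep the child off the MCP stdio stream
  });
}
```

`cwd` is still a path, so validate it like any other before passing it in.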

If you came here expecting filesystem/network scoping from the manifest: it doesn't exist. Build it yourself in tool handlers.
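
For network scoping, a handler-level sketch might look like this. `ALLOWED_ORIGINS`, `checkUrl`, `scopedFetch`, and the localhost port are hypothetical, and it assumes a runtime with global `fetch` (Node 18+).

```typescript
// Hypothetical allowlist: exact scheme + host + port combinations.
const ALLOWED_ORIGINS = new Set(["http://127.0.0.1:8080"]);

// Parse first, then compare origins. String prefix checks are fooled by
// URLs such as http://127.0.0.1:8080@evil.example/.
function checkUrl(raw: string): URL {
  const url = new URL(raw);
  if (!ALLOWED_ORIGINS.has(url.origin)) {
    throw new Error(`Origin not allowed: ${url.origin}`);
  }
  return url;
}

// Assumption: global fetch exists. Redirects are refused so they cannot leave the allowlist.
async function scopedFetch(raw: string) {
  return fetch(checkUrl(raw), { redirect: "error" });
}
```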

If your server's only job is hitting a cloud API, stop — that's a remote server wearing an MCPB costume. The user gains nothing from running it locally, and you're taking on local-security burden for no reason.

---

## MCPB + UI widgets

MCPB servers can serve UI resources exactly like remote MCP apps, because the widget mechanism is transport-agnostic. Examples include a local file picker that browses the actual disk or a dialog that controls a native app.

Widget authoring is covered in the **`build-mcp-app`** skill; it works the same here. The only difference is where the server runs.

---

## Testing

```bash
# Interactive manifest creation (first time)
npx @anthropic-ai/mcpb init

# Run the server directly over stdio, poke it with the inspector
npx @modelcontextprotocol/inspector node server/index.js

# Validate manifest against schema, then pack
npx @anthropic-ai/mcpb validate
npx @anthropic-ai/mcpb pack

# Sign for distribution
npx @anthropic-ai/mcpb sign dist/local-files.mcpb

# Install: drag the .mcpb file onto Claude Desktop
```

Test on a machine **without** your dev toolchain before shipping. "Works on my machine" failures in MCPB almost always trace to a dependency that wasn't actually bundled.
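
A cheap first pass for Node servers, not a substitute for a clean machine: copy `server/` outside the project so Node can't resolve the project's `node_modules`, then start it with an empty environment. `startsInIsolation` is a hypothetical helper, and it assumes the server exits with status 0 once stdin closes.

```typescript
import { spawnSync } from "node:child_process";
import { cpSync, mkdtempSync, rmSync } from "node:fs";
import { tmpdir } from "node:os";
import { join } from "node:path";

// Hypothetical smoke test: does the bundled server load with nothing else around it?
function startsInIsolation(serverDir: string, entry = "index.js"): { ok: boolean; stderr: string } {
  const dir = mkdtempSync(join(tmpdir(), "mcpb-smoke-"));
  try {
    cpSync(serverDir, dir, { recursive: true });
    const result = spawnSync(process.execPath, [join(dir, entry)], {
      cwd: dir,
      env: {}, // drops NODE_PATH, PATH, and other dev-machine settings
      input: "", // stdin closes immediately
      encoding: "utf8",
      timeout: 10_000,
    });
    // Assumption: a healthy stdio server exits 0 when stdin ends.
    return { ok: result.status === 0, stderr: result.stderr ?? "" };
  } finally {
    rmSync(dir, { recursive: true, force: true });
  }
}
```

This only catches dependencies loaded at startup; anything required lazily inside a tool handler still needs a real install test.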

---

## Reference files

- `references/manifest-schema.md` — full `manifest.json` field reference
- `references/local-security.md` — path traversal, sandboxing, least privilege
