# Local MCP Security

**MCPB provides no sandbox.** There's no `permissions` block in the manifest, no filesystem scoping, no network allowlist enforced by the platform. The server process runs with the user's full privileges — it can read any file the user can, spawn any process, hit any network endpoint.

Claude drives that process, and Claude reads content an attacker can control. So **tool inputs are untrusted**, even though they come from an AI the user trusts. A prompt-injected web page can make Claude call your `delete_file` tool with a path you didn't intend.

Your tool handlers are the only defense. Everything below is about building that defense yourself.

---

## Path traversal

The #1 bug in local MCP servers. If you take a path parameter and join it to a root, **resolve and check containment**.

```typescript
import { resolve, relative, isAbsolute } from "node:path";

function safeJoin(root: string, userPath: string): string {
  const full = resolve(root, userPath);
  const rel = relative(root, full);
  if (rel.startsWith("..") || isAbsolute(rel)) {
    throw new Error(`Path escapes root: ${userPath}`);
  }
  return full;
}
```

`resolve` normalizes `..`, symlink segments, etc. `relative` tells you if the result left the root. Don't just `String.includes("..")` — that misses encoded and symlink-based escapes.

**Python equivalent:**

```python
from pathlib import Path

def safe_join(root: Path, user_path: str) -> Path:
    full = (root / user_path).resolve()  # Path.resolve() follows symlinks
    if not full.is_relative_to(root.resolve()):  # Python 3.9+
        raise ValueError(f"Path escapes root: {user_path}")
    return full
```
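
A minimal sketch of why symlinks matter: it plants a link inside the root that points outside, then runs a string-only check and a symlink-following check on the same input. The helper and directory names are hypothetical, and it assumes a platform where creating symlinks is permitted.

```python
import os
import tempfile
from pathlib import Path

def lexical_inside(root: Path, user_path: str) -> bool:
    # Hypothetical helper: string normalization only, never touches the disk
    return Path(os.path.normpath(root / user_path)).is_relative_to(root)

def resolved_inside(root: Path, user_path: str) -> bool:
    # Hypothetical helper: follows symlinks before comparing
    return (root / user_path).resolve().is_relative_to(root.resolve())

def symlink_demo() -> tuple[bool, bool]:
    with tempfile.TemporaryDirectory() as tmp:
        base = Path(tmp).resolve()
        root, outside = base / "root", base / "outside"
        root.mkdir()
        outside.mkdir()
        (outside / "secret.txt").write_text("secret")
        # root/link points at a directory outside the root
        (root / "link").symlink_to(outside, target_is_directory=True)
        target = "link/secret.txt"
        return lexical_inside(root, target), resolved_inside(root, target)
```

`symlink_demo()` returns `(True, False)`: the input contains no `..`, so the string-only check accepts it, while the resolved check sees the real location.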

---

## Roots — ask the host, don't hardcode

Before hardcoding `ROOT` from a config env var, check if the host supports `roots/list`. This is the spec-native way to get user-approved workspace boundaries.

```typescript
import { McpServer } from "@modelcontextprotocol/sdk/server/mcp.js";

const server = new McpServer({ name: "...", version: "..." });

let allowedRoots: string[] = [];
server.server.oninitialized = async () => {
  const caps = server.getClientCapabilities();
  if (caps?.roots) {
    const { roots } = await server.server.listRoots();
    allowedRoots = roots.map(r => new URL(r.uri).pathname);
  } else {
    allowedRoots = [process.env.ROOT_DIR ?? process.cwd()];
  }
};
```

```python
# fastmcp — inside a tool handler
async def my_tool(ctx: Context) -> str:
    try:
        roots = await ctx.list_roots()
        allowed = [urlparse(r.uri).path for r in roots]
    except Exception:
        allowed = [os.environ.get("ROOT_DIR", os.getcwd())]
```

If roots are available, use them. If not, fall back to config. Either way, validate every path against the allowed set.
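
One way to validate against several roots, sketched with hypothetical helpers (`root_from_uri`, `resolve_in_roots`). It assumes local `file://` URIs and that relative paths are anchored at the first root.

```python
from pathlib import Path
from urllib.parse import urlparse
from urllib.request import url2pathname

def root_from_uri(uri: str) -> Path:
    # Hypothetical helper. Assumption: only local file:// roots are usable
    parsed = urlparse(uri)
    if parsed.scheme != "file":
        raise ValueError(f"Unsupported root: {uri}")
    return Path(url2pathname(parsed.path)).resolve()  # decodes %20 etc.

def resolve_in_roots(roots: list[Path], user_path: str) -> Path:
    # Hypothetical helper. Fail closed: no roots means no access
    if not roots:
        raise PermissionError("No allowed roots")
    # Assumption: relative paths join the first root; absolute paths replace it
    full = (roots[0] / user_path).resolve()
    if any(full.is_relative_to(r.resolve()) for r in roots):
        return full
    raise PermissionError(f"Path outside allowed roots: {user_path}")
```

The empty-list case matters: a host can support roots and still return none, and that should deny access rather than widen it.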

---

## Command injection

If you spawn processes, **never pass user input through a shell**.

```typescript
// ❌ catastrophic
exec(`git log ${branch}`);

// ✅ array-args, no shell
execFile("git", ["log", branch]);
```

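If you're wrapping a CLI, build the full argv as an array. That stops shell injection but not argument injection: a value starting with `-` can still be parsed as a flag. If the tool accepts flags at all, validate each one against an allowlist.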
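
A minimal Python sketch of the same `git log` wrapper. The function names, the contents of `ALLOWED_FLAGS`, and the 30-second timeout are assumptions for illustration.

```python
import subprocess

# Assumption: the only flags this hypothetical tool needs to expose
ALLOWED_FLAGS = {"--oneline", "--stat", "--no-merges"}

def build_git_log_argv(branch: str, flags: list[str]) -> list[str]:
    for flag in flags:
        if flag not in ALLOWED_FLAGS:
            raise ValueError(f"Flag not allowed: {flag}")
    # A positional value starting with "-" would be parsed as a flag
    if not branch or branch.startswith("-"):
        raise ValueError(f"Invalid branch: {branch!r}")
    # Trailing "--" makes git treat branch as a revision, not a path
    return ["git", "log", *flags, branch, "--"]

def git_log(repo: str, branch: str, flags: list[str]) -> str:
    # List argv with the default shell=False: no shell parses the input
    result = subprocess.run(
        build_git_log_argv(branch, flags),
        cwd=repo, capture_output=True, text=True, timeout=30, check=True,
    )
    return result.stdout
```

Keeping argv construction in a pure function lets you unit-test the validation without spawning anything.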

---

## Read-only by default

Split read and write into separate tools. Most workflows only need read. A read-only tool can't be weaponized into data loss, no matter what arguments Claude is tricked into passing. It can still leak data, so read tools need path checks too.

```
list_files   ← safe to call freely
read_file    ← safe to call freely
write_file   ← separate tool, separate scrutiny
delete_file  ← consider not shipping this at all
```

Pair this with tool annotations — `readOnlyHint: true` on every read tool, `destructiveHint: true` on delete/overwrite tools. Hosts surface these in permission UI (auto-approve reads, confirm-dialog destructive). See `../build-mcp-server/references/tool-design.md`.
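
A small sketch of a pre-ship check that annotations match the read/write split. Tools are modeled as plain dicts with `name` and `annotations`; `annotation_problems` and the hand-maintained `DESTRUCTIVE` set are hypothetical, not part of any SDK.

```python
# Assumption: tools as plain dicts holding only the fields this check needs
TOOLS = [
    {"name": "list_files", "annotations": {"readOnlyHint": True}},
    {"name": "read_file", "annotations": {"readOnlyHint": True}},
    {"name": "write_file", "annotations": {"readOnlyHint": False, "destructiveHint": True}},
    {"name": "delete_file", "annotations": {"readOnlyHint": False, "destructiveHint": True}},
]
# Hypothetical list of tools that delete or overwrite; all others are treated as reads
DESTRUCTIVE = {"write_file", "delete_file"}

def annotation_problems(tools: list[dict], destructive: set[str]) -> list[str]:
    problems = []
    for tool in tools:
        name, ann = tool["name"], tool.get("annotations", {})
        if name in destructive:
            # Must be marked destructive and must not claim to be read-only
            if ann.get("readOnlyHint") or ann.get("destructiveHint") is not True:
                problems.append(f"{name}: needs destructiveHint, not readOnlyHint")
        elif ann.get("readOnlyHint") is not True:
            problems.append(f"{name}: missing readOnlyHint")
    return problems
```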

If you ship write/delete, consider requiring explicit confirmation via elicitation (see `../build-mcp-server/references/elicitation.md`) or a confirmation widget (see `build-mcp-app`) so the user approves each destructive call.
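
A minimal sketch of that gate. `confirm` is a hypothetical callback standing in for whatever elicitation or widget call you use, and `path` is assumed to have already passed the containment check.

```python
from collections.abc import Awaitable, Callable
from pathlib import Path

# Hypothetical: shows a prompt to the user and reports whether they approved
Confirm = Callable[[str], Awaitable[bool]]

async def delete_file(path: Path, confirm: Confirm) -> str:
    # Assumption: path was already validated against the allowed roots
    try:
        approved = await confirm(f"Delete {path}?")
    except Exception:
        # Fail closed: if the user can't be asked, nothing is deleted
        return "Confirmation unavailable; nothing deleted."
    if approved is not True:
        return "Cancelled; nothing deleted."
    path.unlink()
    return f"Deleted {path.name}."
```

The approval has to come from the user through the host. A `confirmed: true` tool parameter is no substitute, because Claude fills that in itself.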

---

## Resource limits

Claude will happily ask to read a 4GB log file. Cap everything:

```typescript
const MAX_BYTES = 1_000_000;
const buf = await readFile(path);
if (buf.length > MAX_BYTES) {
  return {
    content: [{
      type: "text",
      text: `File is ${buf.length} bytes — too large. Showing first ${MAX_BYTES}:\n\n`
            + buf.subarray(0, MAX_BYTES).toString("utf8"),
    }],
  };
}
```

Same for directory listings (cap entry count), search results (cap matches), and anything else unbounded.
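
A rough sketch for listings and search, with hypothetical function names and arbitrary limits. Both stop iterating at the cap rather than collecting everything and slicing afterwards.

```python
import os
from collections.abc import Iterable
from itertools import islice

MAX_ENTRIES = 500  # assumed limit
MAX_MATCHES = 100  # assumed limit

def list_dir_capped(path: str, limit: int = MAX_ENTRIES) -> tuple[list[str], bool]:
    # scandir is lazy; fetch one extra entry to detect truncation
    with os.scandir(path) as it:
        names = [entry.name for entry in islice(it, limit + 1)]
    return sorted(names[:limit]), len(names) > limit

def search_capped(
    lines: Iterable[str], needle: str, limit: int = MAX_MATCHES
) -> tuple[list[str], bool]:
    # The generator stops consuming input once limit + 1 matches are found
    matches = list(islice((line for line in lines if needle in line), limit + 1))
    return matches[:limit], len(matches) > limit
```

Include the truncation flag in the tool result so Claude narrows the request instead of treating a partial answer as complete.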

---

## Secrets

- **Config secrets** (`sensitive: true` in manifest `user_config`): host stores in OS keychain, delivers via env var. Don't log them. Don't include them in tool results.
- **Never store secrets in plaintext files.** If the host's keychain integration isn't enough, use `keytar` (Node) / `keyring` (Python) yourself.
- **Tool results flow into the chat transcript.** Anything you return, the user (and any log export) can see. Redact before returning.
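
A minimal redaction sketch, assuming the secrets arrive in env vars whose names you know. `API_TOKEN`, `DB_PASSWORD`, and `redact` are hypothetical.

```python
import os
import re
from collections.abc import Mapping

# Hypothetical names: list the env vars your sensitive config maps to
SECRET_ENV_VARS = ("API_TOKEN", "DB_PASSWORD")

def redact(text: str, env: Mapping[str, str] = os.environ) -> str:
    values = [env[name] for name in SECRET_ENV_VARS if env.get(name)]
    if not values:
        return text
    # Longest first, so a secret that starts with another is masked whole
    values.sort(key=len, reverse=True)
    pattern = "|".join(re.escape(v) for v in values)
    return re.sub(pattern, "[REDACTED]", text)
```

Run it on error messages and subprocess output too. Exact matching misses encoded forms (base64, URL-encoded), so treat it as a backstop rather than a reason to return sensitive output.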

---

## Checklist before shipping

- [ ] Every path parameter goes through a containment check
- [ ] No `exec()` / `shell=True`; `execFile` / array argv only
- [ ] Write/delete split from read tools; `readOnlyHint`/`destructiveHint` annotations set
- [ ] Size caps on file reads, listing lengths, search results
- [ ] Secrets never logged or returned in tool results
- [ ] Tested with adversarial inputs: `../../etc/passwd`, `; rm -rf ~`, 10GB file
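
A starting point for the adversarial-input item, with hypothetical helper names. It swaps the destructive shell payload for a harmless canary, and assumes a filesystem that supports sparse files for the oversized-file case.

```python
import subprocess
import sys
from collections.abc import Callable
from pathlib import Path

BAD_PATHS = ["../../etc/passwd", "/etc/passwd", "sub/../../outside"]
SHELL_CANARY = "; echo INJECTED"  # harmless stand-in for `; rm -rf ~`

def accepted_inputs(check: Callable[[str], object], inputs: list[str]) -> list[str]:
    # Hypothetical helper: returns the inputs the validator failed to reject
    accepted = []
    for value in inputs:
        try:
            check(value)
        except (ValueError, PermissionError):
            continue
        accepted.append(value)
    return accepted

def received_arg(payload: str) -> str:
    # Spawns a child with list argv and returns what it saw as argv[1]
    argv = [sys.executable, "-c", "import sys; print(sys.argv[1])", payload]
    result = subprocess.run(argv, capture_output=True, text=True, check=True)
    return result.stdout.rstrip("\n")

def make_large_file(path: Path, size: int = 10 * 1024**3) -> None:
    # Assumption: the filesystem stores this sparsely, using little real disk
    with path.open("wb") as f:
        f.truncate(size)
```

Assert that `accepted_inputs` comes back empty for your path validator. `received_arg` illustrates the property to test in your own spawn wrapper: the canary arrives as one literal argument and nothing executes it.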
