# MCPB Manifest Schema (v0.4)

Validated against `github.com/anthropics/mcpb/schemas/mcpb-manifest-v0.4.schema.json`. The schema sets `additionalProperties: false`, so unknown keys (including misspelled ones) are rejected. Add a `"$schema"` key pointing at the schema URL to get validation in your editor.

---

## Top-level fields

| Field | Required | Description |
|---|---|---|
| `manifest_version` | ✅ | Schema version. Use `"0.4"`. |
| `name` | ✅ | Package identifier (lowercase, hyphens). Must be unique. |
| `version` | ✅ | Semver version of YOUR package (not the schema version). |
| `description` | ✅ | One-line summary. Shown in marketplace. |
| `author` | ✅ | `{name, email?, url?}` |
| `server` | ✅ | Entry point and launch config. See below. |
| `display_name` | | Human-friendly name. Falls back to `name`. |
| `long_description` | | Markdown. Shown on detail page. |
| `icon` / `icons` | | Path(s) to icon file(s) in the bundle. |
| `homepage` / `repository` / `documentation` / `support` | | URLs. |
| `license` | | SPDX identifier. |
| `keywords` | | String array for search. |
| `user_config` | | Install-time config fields. See below. |
| `compatibility` | | Host/platform/runtime requirements. See below. |
| `tools` / `prompts` | | Optional declarative list for marketplace display. Not enforced at runtime. |
| `tools_generated` / `prompts_generated` | | `true` if tools/prompts are generated dynamically and can't be listed statically. |
| `screenshots` | | Array of image paths. |
| `localization` | | i18n bundles. |
| `privacy_policies` | | URLs. |
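
A minimal sketch of what the "Required" column and `additionalProperties: false` mean for top-level keys. `checkTopLevel` is a hypothetical helper, and the key lists are copied from this table (plus `$schema`), so they may be narrower than the real schema. It checks key names only, not value shapes.

```javascript
// Key lists copied from the table; the schema may accept more (assumption).
const REQUIRED = ["manifest_version", "name", "version", "description", "author", "server"];
const OPTIONAL = [
  "$schema", "display_name", "long_description", "icon", "icons", "homepage",
  "repository", "documentation", "support", "license", "keywords", "user_config",
  "compatibility", "tools", "prompts", "tools_generated", "prompts_generated",
  "screenshots", "localization", "privacy_policies",
];

// Hypothetical helper: reports missing required keys and unrecognized keys.
function checkTopLevel(manifest) {
  const allowed = new Set([...REQUIRED, ...OPTIONAL]);
  return {
    missing: REQUIRED.filter((key) => !(key in manifest)),
    unknown: Object.keys(manifest).filter((key) => !allowed.has(key)),
  };
}

// A common mistake: a top-level `entry` key instead of a `server` block.
const report = checkTopLevel({
  manifest_version: "0.4",
  name: "hello",
  version: "0.1.0",
  description: "Minimal MCPB server.",
  author: { name: "Your Name" },
  entry: "server/index.js",
});
console.log(report); // { missing: [ 'server' ], unknown: [ 'entry' ] }
```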

---

## `server` — launch configuration

```json
"server": {
  "type": "node",
  "entry_point": "server/index.js",
  "mcp_config": {
    "command": "node",
    "args": ["${__dirname}/server/index.js"],
    "env": {
      "API_KEY": "${user_config.apiKey}",
      "ROOT_DIR": "${user_config.rootDir}"
    }
  }
}
```

| Field | Description |
|---|---|
| `type` | `"node"`, `"python"`, or `"binary"` |
| `entry_point` | Bundle-relative path to the main file. Informational: the launch itself uses `mcp_config`. |
| `mcp_config.command` | Executable to launch. |
| `mcp_config.args` | Argv array. Use `${__dirname}` for bundle-relative paths. |
| `mcp_config.env` | Environment variables. Use `${user_config.<key>}` to substitute user config. |

**Substitution variables** (in `args` and `env` only):
- `${__dirname}` — absolute path to the unpacked bundle directory
- `${user_config.<key>}` — value the user entered at install time
- `${HOME}` — user's home directory
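
The expansion can be pictured as a plain string replacement. This is a sketch, not the host's implementation: `substitute`, the `ctx` field names, and the sample paths are hypothetical.

```javascript
// Hypothetical model of host-side expansion for the three variables listed.
function substitute(template, ctx) {
  const prefix = "user_config.";
  return template.replace(/\$\{(__dirname|HOME|user_config\.[^}]+)\}/g, (match, name) => {
    if (name === "__dirname") return ctx.bundleDir;
    if (name === "HOME") return ctx.home;
    return String(ctx.userConfig[name.slice(prefix.length)]);
  });
}

// Hypothetical install location and user input.
const ctx = {
  bundleDir: "/opt/bundles/hello",
  home: "/home/alice",
  userConfig: { rootDir: "/home/alice/Documents" },
};

console.log(substitute("${__dirname}/server/index.js", ctx)); // /opt/bundles/hello/server/index.js
console.log(substitute("${user_config.rootDir}", ctx)); // /home/alice/Documents
```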

**There are no auto-prefixed env vars.** The env var names your server reads are exactly what you declare in `mcp_config.env`. If you write `"ROOT_DIR": "${user_config.rootDir}"`, your server reads `process.env.ROOT_DIR`.
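
A minimal sketch of the server side, assuming the `API_KEY` and `ROOT_DIR` mappings from the `server` example plus a hypothetical `"MAX_RESULTS": "${user_config.maxResults}"` entry. `readConfig` and its fallback of 50 are illustrative. Environment variables are always strings, so numeric settings need converting.

```javascript
// Hypothetical helper: pass process.env in a real server.
function readConfig(env) {
  if (!env.API_KEY) {
    throw new Error("API_KEY is not set; check server.mcp_config.env");
  }
  // MAX_RESULTS is a hypothetical mapping; unset or empty falls back to 50.
  const maxResults = env.MAX_RESULTS ? Number(env.MAX_RESULTS) : 50;
  if (!Number.isFinite(maxResults)) {
    throw new Error(`MAX_RESULTS is not a number: ${env.MAX_RESULTS}`);
  }
  return { apiKey: env.API_KEY, rootDir: env.ROOT_DIR, maxResults };
}

// Stand-in for process.env; every value is a string.
const config = readConfig({ API_KEY: "test-key", ROOT_DIR: "/data", MAX_RESULTS: "25" });
console.log(config.maxResults); // 25
```

Taking `env` as a parameter keeps the function testable without mutating `process.env`.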

---

## `user_config` — install-time settings

```json
"user_config": {
  "apiKey": {
    "type": "string",
    "title": "API Key",
    "description": "Your service API key. Stored encrypted.",
    "sensitive": true,
    "required": true
  },
  "rootDir": {
    "type": "directory",
    "title": "Root directory",
    "description": "Directory to expose to the server.",
    "default": "${HOME}/Documents"
  },
  "maxResults": {
    "type": "number",
    "title": "Max results",
    "description": "Maximum items returned per query.",
    "default": 50,
    "min": 1,
    "max": 500
  }
}
```

| Field | Required | Description |
|---|---|---|
| `type` | ✅ | `"string"`, `"number"`, `"boolean"`, `"directory"`, `"file"` |
| `title` | ✅ | Form label. |
| `description` | ✅ | Help text under the input. |
| `default` | | Pre-filled value. Supports `${HOME}`. |
| `required` | | If `true`, install blocks until filled. |
| `sensitive` | | If `true`, the value is stored in the OS keychain and masked in the UI. **NOT `secret`**: that field doesn't exist. |
| `multiple` | | If `true`, user can enter multiple values (array). |
| `min` / `max` | | Numeric bounds (for `type: "number"`). |

The `directory` and `file` types render native OS pickers. Prefer them over free-text `string` paths: they are easier to use and less prone to mistyped paths.

---

## `compatibility` — gate installs

```json
"compatibility": {
  "claude_desktop": ">=1.0.0",
  "platforms": ["darwin", "win32", "linux"],
  "runtimes": { "node": ">=20" }
}
```

| Field | Description |
|---|---|
| `claude_desktop` | Semver range. Install blocked if host is older. |
| `platforms` | OS allowlist. Subset of `["darwin", "win32", "linux"]`. |
| `runtimes` | Required runtime versions, e.g. `{"node": ">=20"}` or `{"python": ">=3.11"}`. |
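
A rough model of the install gate for a `compatibility` block that declares all three fields. `satisfiesGte`, `blockers`, and the `host` shape are hypothetical, and the comparison is a simplified stand-in for full semver: it handles only `>=` ranges over numeric versions.

```javascript
// Simplified stand-in for semver: supports only ">=X", ">=X.Y", ">=X.Y.Z".
function satisfiesGte(range, version) {
  const match = /^>=\s*(\d+(?:\.\d+){0,2})$/.exec(range);
  if (!match) throw new Error(`unsupported range: ${range}`);
  const want = match[1].split(".").map(Number);
  const have = version.split(".").map(Number);
  for (let i = 0; i < 3; i++) {
    const diff = (have[i] ?? 0) - (want[i] ?? 0); // Missing parts count as 0.
    if (diff !== 0) return diff > 0;
  }
  return true;
}

// Hypothetical helper: names every compatibility field the host fails.
function blockers(compat, host) {
  const failed = [];
  if (!satisfiesGte(compat.claude_desktop, host.version)) {
    failed.push("claude_desktop");
  }
  if (!compat.platforms.includes(host.platform)) {
    failed.push("platforms");
  }
  for (const [name, range] of Object.entries(compat.runtimes)) {
    const installed = host.runtimes[name];
    if (!installed || !satisfiesGte(range, installed)) failed.push(`runtimes.${name}`);
  }
  return failed;
}

const compat = {
  claude_desktop: ">=1.0.0",
  platforms: ["darwin", "win32", "linux"],
  runtimes: { node: ">=20" },
};
// Hypothetical host whose Node runtime is too old.
const host = { version: "1.2.0", platform: "linux", runtimes: { node: "18.19.0" } };
console.log(blockers(compat, host)); // [ 'runtimes.node' ]
```

The `platforms` strings match the values Node reports in `process.platform`.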

---

## Minimal valid manifest

```json
{
  "$schema": "https://raw.githubusercontent.com/anthropics/mcpb/main/schemas/mcpb-manifest-v0.4.schema.json",
  "manifest_version": "0.4",
  "name": "hello",
  "version": "0.1.0",
  "description": "Minimal MCPB server.",
  "author": { "name": "Your Name" },
  "server": {
    "type": "node",
    "entry_point": "server/index.js",
    "mcp_config": {
      "command": "node",
      "args": ["${__dirname}/server/index.js"]
    }
  }
}
```

---

## What MCPB does NOT have

- **No `permissions` block.** There is no manifest-level filesystem/network/process scoping. The server runs with full user privileges. Enforce boundaries in your tool handlers — see `local-security.md`.
- **No auto env var prefix.** There is no `MCPB_CONFIG_*` convention. Map each config value to an env var explicitly in `server.mcp_config.env`.
- **No `entry` field.** Use `server.entry_point`.
- **No `minHostVersion`.** Use `compatibility.claude_desktop`.
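
Because there is no `permissions` block, a tool handler has to confine file access itself. A minimal sketch, assuming the handler receives a caller-supplied path and a configured root such as `ROOT_DIR`; `resolveInside` and the sample paths are hypothetical.

```javascript
const path = require("node:path");

// Hypothetical helper: resolves `requested` against `rootDir` and rejects escapes.
// Lexical check only; it does not follow symlinks.
function resolveInside(rootDir, requested) {
  const root = path.resolve(rootDir);
  const target = path.resolve(root, requested);
  const rel = path.relative(root, target);
  // A leading ".." segment, or an absolute result (another drive on Windows), is outside root.
  if (rel === ".." || rel.startsWith(".." + path.sep) || path.isAbsolute(rel)) {
    throw new Error(`path escapes root: ${requested}`);
  }
  return target;
}

console.log(resolveInside("/srv/docs", "notes/a.txt")); // On POSIX: /srv/docs/notes/a.txt
```

Using `path.relative` avoids the pitfall of a bare string-prefix test, which would accept `/srv/docs-private` as being inside `/srv/docs`. To guard against symlinks as well, resolve both paths with `fs.realpath` before comparing.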
